# commerce-builder (Claude Code plugin)

Six skills and four commands for building a shopping agent or a merchant agent on the packages
in this repo ([`../../README.md`](../../README.md)), or for moving an existing agent onto them.
Skills and commands both load when a conversation matches their description, and you can also
type a command directly. The commands read the reference repo (this checkout, an existing local
clone, or a fresh clone) while they run. The plugin runs no code of its own.

## Install

```bash
claude plugin marketplace add anthropics/commerce-agents     # or the path of a local clone
claude plugin install commerce-builder@claude-commerce-agents
```

## Commands

| Command | What it does |
|---|---|
| [`/scaffold-commerce-agent`](commands/scaffold-commerce-agent.md) | Interviews you about your stack, plays the plan back, and scaffolds a shopping agent, a merchant agent, or both on the reference packages |
| [`/add-commerce-flow <flow>`](commands/add-commerce-flow.md) | Adds one shopping or merchant flow to an existing agent: copies its skill, wires the tools it calls, authors its first eval cases |
| [`/author-commerce-evals`](commands/author-commerce-evals.md) | Builds the eval suite: a runner, the first ten cases against your own catalog, and a replay gate for CI |
| [`/review-commerce-agent`](commands/review-commerce-agent.md) | Maps an agent you already run, compares it with the reference row by row, and converts the rows you pick |

`/scaffold-commerce-agent` and `/review-commerce-agent` write what they learn to your project's
`CLAUDE.md` under `## Commerce agent decision record`; the other two commands read that section
instead of asking you again.
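
To check what the decision record holds before running the next command, you can print just that
section. A minimal sketch: `decision_record` is a hypothetical helper, not part of the plugin, and it
assumes the section ends at the next level-1 or level-2 heading or at the end of the file.

```bash
# Hypothetical helper: print the decision-record section of a Markdown file (default: CLAUDE.md).
# Assumption: the section ends at the next "# " or "## " heading, or at end of file.
decision_record() {
  awk '
    # Each level-1 or level-2 heading either opens the section or closes it.
    /^##? / { inside = ($0 == "## Commerce agent decision record") }
    # Print every line inside the section, its heading and subheadings included.
    inside
  ' "${1:-CLAUDE.md}"
}
```

Run `decision_record` from your project root; empty output suggests no record has been written yet.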

## Skills

| Skill | Rules for |
|---|---|
| [`commerce-architecture`](skills/commerce-architecture/) | One model per conversation, the backend interface, and which layer (tool description, prompt, skill) a rule belongs in |
| [`commerce-prompt-caching`](skills/commerce-prompt-caching/) | Keeping the static prompt and tool list byte-stable, and checking that requests hit the cache |
| [`commerce-ui-tools`](skills/commerce-ui-tools/) | Presentation tools, server-side enrichment, the event stream, and adding a component |
| [`commerce-trust-safety`](skills/commerce-trust-safety/) | Fencing, provenance and caps, identity, gate state, memory writes, adversarial cases |
| [`commerce-evals`](skills/commerce-evals/) | The case shape, the scorers, hostile fixtures, and the run pattern |
| [`commerce-merchant-operations`](skills/commerce-merchant-operations/) | Staged changes, guardrails, host approval, metrics from tool results, and marketplace scoping |
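
The byte-stability rule in `commerce-prompt-caching` can be spot-checked by rendering the static
prompt and tool list twice and comparing the bytes. This is a sketch, not the skill's own check:
`byte_stable` is a hypothetical helper, and it assumes you have some command that prints the static
part of a request.

```bash
# Hypothetical helper: succeed only if two runs of the given command print identical bytes.
# Assumption: the command passed in prints your static prompt and tool list to stdout.
byte_stable() {
  local first second rc=0
  first=$(mktemp)
  second=$(mktemp)
  # The one-second pause lets a timestamp with seconds resolution change between runs.
  # A failing command or any differing byte sets rc to 1.
  "$@" > "$first" && sleep 1 && "$@" > "$second" && cmp -s "$first" "$second" || rc=1
  rm -f "$first" "$second"
  return "$rc"
}
```

For example, `byte_stable ./print-static-prefix` (a hypothetical script of yours) would catch a
per-second timestamp or a random ID in the prefix. It does not prove that requests hit the cache;
that still needs checking against live responses.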

## Path

1. Run `/scaffold-commerce-agent`, then wire the backend methods it stubbed. If you already run an
   agent, start with `/review-commerce-agent` instead and convert the rows you pick.
2. Run `/add-commerce-flow` for each flow in your v1 index.
3. Run `/author-commerce-evals`, and re-record after every prompt, skill, or runtime change.
4. Deploy per [`../../docs/deployment.md`](../../docs/deployment.md).
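
The re-record rule in step 3 is easy to forget, so one option is to have CI notice stale recordings.
A minimal sketch that fingerprints the files a recording depends on: the three function names, the
stamp file, and the watched paths are hypothetical, and this is not the replay gate that
`/author-commerce-evals` builds.

```bash
# Hypothetical helper: one checksum over the names, sizes, and contents of all files under the paths.
# cksum is a CRC, enough to spot accidental drift but not tampering.
fingerprint() {
  find "$@" -type f -exec cksum {} + | LC_ALL=C sort | cksum
}

# Hypothetical helper: call right after re-recording. Usage: mark_recorded STAMP PATH...
# Assumption: STAMP lives outside the watched paths, or writing it would change the fingerprint.
mark_recorded() {
  local stamp=$1
  shift
  fingerprint "$@" > "$stamp"
}

# Hypothetical helper: succeed only if STAMP exists and the watched files still match it.
recordings_fresh() {
  local stamp=$1
  shift
  [ -f "$stamp" ] && [ "$(fingerprint "$@")" = "$(cat "$stamp")" ]
}
```

With hypothetical paths, run `mark_recorded evals/.stamp prompts skills` after recording and
`recordings_fresh evals/.stamp prompts skills` in CI. Add a lockfile to both path lists to cover
dependency changes in the runtime as well.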

The deployment itself wires authentication and the memory controls it owes its users;
[`../../docs/safety.md`](../../docs/safety.md) lists them. Where this plugin's text and the
reference code disagree, the code is right.
