---
description: Add one shopping or merchant flow to an existing commerce agent by copying its skill from the reference, wiring the tools it calls, and authoring its first eval cases. Use when an agent built on the reference packages needs another flow (search, planning, purchase research, memory across sessions, or order care for shoppers; performance, listings, inventory, pricing, or campaigns for merchants).
argument-hint: "<flow-name> (shopping or merchant; the body lists them)"
---

Add a flow to the user's agent. Requested flow:

$ARGUMENTS

If the request names no recognized flow, list the ten flows, one line each, with shopping and
merchant flows grouped separately, and ask which to add. A shopping flow goes into a shopping agent
and a merchant flow into a merchant agent. Cart, checkout, and presentation are not flows: every
agent carries those tools, and their rules live in the static prompt and tool descriptions (the
layer table is in the commerce-architecture skill). A request to "add cart" or "add UI" therefore
means checking the base tools named under each table below and pinning their behaviors in Step 4.
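
A minimal sketch of that routing, assuming an exact match on the flow names from the Step 3 tables;
`FLOWS` and `resolve_role` are hypothetical names, not part of the reference.

```python
from typing import Optional

# Flow names are the ones in the Step 3 tables; FLOWS and resolve_role are hypothetical.
FLOWS = {
    "shopping": (
        "search-discovery", "planning-goals", "purchase-research",
        "memory-personalization", "customer-care",
    ),
    "merchant": (
        "performance-insights", "catalog-listings", "inventory-operations",
        "pricing-promotions", "marketing-campaigns",
    ),
}


def resolve_role(argument: str) -> Optional[str]:
    """Return the role that owns the flow, or None when the name is not a flow."""
    name = argument.strip().lower()
    for role, names in FLOWS.items():
        if name in names:
            return role
    return None
```

`resolve_role("cart")` returns `None` because cart is not a flow.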

## Step 1: Locate things

1. The reference (`anthropics/commerce-agents`): the current repo, a local clone, or a fresh clone.
2. The user's agent: its skills directory, backend, and config; a project from
   `/scaffold-commerce-agent` has all three. If there is no agent, stop and suggest that command.
3. The `## Commerce agent decision record` section of the project's `CLAUDE.md`. It gives the
   role, the renderer modes, which backend methods are stubs, the v1 index, and, for a merchant
   agent, the approval surface and the `require_host_approval` value; confirm only the entries this
   flow changes. Before wiring a `stage_*` tool, have the user restate the approval entries. If the
   record is missing, ask whether the systems behind the flow exist and whether each surface renders
   the flow's components, then offer to start the record with the answers. If the project has both
   roles, the flow name decides which agent gets the flow.
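
One way to pull the record out of `CLAUDE.md`, sketched under the assumption that the section ends
at the next level-1 or level-2 heading and holds no code fence with a line starting `# `;
`read_decision_record` is a hypothetical helper.

```python
from typing import Optional

HEADING = "## Commerce agent decision record"


def read_decision_record(claude_md: str) -> Optional[str]:
    """Hypothetical helper: return the record's body, or None when the section is absent."""
    lines = [line.rstrip() for line in claude_md.splitlines()]
    if HEADING not in lines:
        return None
    body = []
    for line in lines[lines.index(HEADING) + 1:]:
        # Assumption: the next level-1 or level-2 heading closes the section.
        if line.startswith(("# ", "## ")):
            break
        body.append(line)
    return "\n".join(body).strip()
```

A `None` result is the missing-record case: ask the questions and offer to start the record.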

## Step 2: Copy the skill

Copy the `shopping-agent/skills/<flow>/` or `merchant-agent/skills/<flow>/` directory from the
reference into the project's skills directory unchanged (the loader reads
`skills/<flow>/SKILL.md`). A scaffolded project parks its unindexed flows under
`skills/_staged/<flow>/`, which the loader does not read: move that directory up one level. If a
copy already exists in either place, compare it with the reference instead of copying over it.
Indexing the flow changes the static prompt; the commerce-prompt-caching skill says what that costs
and when to do it.
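
A minimal sketch of the copy, move, and compare rule. The helper names (`same_tree`,
`install_flow`), the returned status strings, and the byte-for-byte comparison are assumptions.

```python
import filecmp
import shutil
import tempfile
from pathlib import Path


def same_tree(left: Path, right: Path) -> bool:
    """Hypothetical helper: True when both trees hold the same files with the same bytes."""
    def files(root: Path) -> list:
        return sorted(p.relative_to(root) for p in root.rglob("*") if p.is_file())

    names = files(left)
    return names == files(right) and all(
        filecmp.cmp(left / name, right / name, shallow=False) for name in names
    )


def install_flow(reference_skills: Path, project_skills: Path, flow: str) -> str:
    """Hypothetical helper: put the flow where the loader reads it, never overwriting a copy."""
    source = reference_skills / flow
    target = project_skills / flow
    staged = project_skills / "_staged" / flow
    if not target.exists() and staged.is_dir():
        shutil.move(str(staged), str(target))  # up one level, out of _staged
    if target.exists():
        return "matches" if same_tree(source, target) else "differs"
    shutil.copytree(source, target)
    return "copied"


with tempfile.TemporaryDirectory() as tmp:
    reference, project = Path(tmp, "reference"), Path(tmp, "skills")
    for flow in ("customer-care", "planning-goals"):
        (reference / flow).mkdir(parents=True)
        (reference / flow / "SKILL.md").write_text("reference text\n")
    # A staged copy that was edited locally.
    (project / "_staged" / "planning-goals").mkdir(parents=True)
    (project / "_staged" / "planning-goals" / "SKILL.md").write_text("edited text\n")

    results = [
        install_flow(reference, project, "customer-care"),   # copied
        install_flow(reference, project, "customer-care"),   # matches
        install_flow(reference, project, "planning-goals"),  # differs
    ]
```

Returning `differs` rather than overwriting keeps any local edit to the skill intact.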

## Step 3: Wire the tools

A Python project imports the registry and executor, so wiring means implementing the backend
methods behind the tools below. A ported project also ports the tool contracts from
`shopping-agent/core/shopping_agent/tools/registry.py` or
`merchant-agent/core/merchant_agent/tools/registry.py` and the handlers from the role's
`executor.py`. A method whose backing system is missing becomes a typed stub, per the wiring table
in `/scaffold-commerce-agent`, so the flow can run against stubs first.

Shopping flows:

| Flow | Read and write tools | Presentation tools |
|---|---|---|
| `search-discovery` | `search_products`, `get_product_details`; `web_search` when `enable_web_search` is set | `present_products`, `present_comparison` |
| `planning-goals` | `search_products` | `present_plan`, `present_guide` |
| `purchase-research` | `search_policies` (buying guides), `search_products`, `get_product_details`; `web_search` when `enable_web_search` is set | `present_guide`, `present_comparison`, `present_products` |
| `memory-personalization` | `save_memory`, `recall_memories`, both backed by a `MemoryStore` | none |
| `customer-care` | `get_orders`, `get_order_status`, `search_policies` | `present_order_status`, `present_guide` |

Every shopping agent also has `load_skill`, `get_cart`, `add_to_cart`, `update_cart_item`,
`remove_from_cart`, `get_preferences`, `get_fulfillment_options`, `checkout`, and
`present_suggestions`, plus `present_disclosure` when `enable_disclosures` is set.
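
The shopping table and base list can be read as a set computation, which gives a quick list of
what is left to wire. Tool and flag names come from this section; `tools_for` and the constant
names are hypothetical.

```python
# Tool names are from the shopping table and base list; the constant names are hypothetical.
BASE_TOOLS = frozenset({
    "load_skill", "get_cart", "add_to_cart", "update_cart_item", "remove_from_cart",
    "get_preferences", "get_fulfillment_options", "checkout", "present_suggestions",
})
FLOW_TOOLS = {
    "search-discovery": {
        "search_products", "get_product_details", "present_products", "present_comparison",
    },
    "planning-goals": {"search_products", "present_plan", "present_guide"},
    "purchase-research": {
        "search_policies", "search_products", "get_product_details",
        "present_guide", "present_comparison", "present_products",
    },
    "memory-personalization": {"save_memory", "recall_memories"},
    "customer-care": {
        "get_orders", "get_order_status", "search_policies",
        "present_order_status", "present_guide",
    },
}
WEB_SEARCH_FLOWS = {"search-discovery", "purchase-research"}


def tools_for(flow: str, enable_web_search: bool = False, enable_disclosures: bool = False) -> set:
    """Hypothetical helper: every tool the flow needs under the given config flags."""
    tools = set(BASE_TOOLS) | FLOW_TOOLS[flow]
    if enable_web_search and flow in WEB_SEARCH_FLOWS:
        tools.add("web_search")
    if enable_disclosures:
        tools.add("present_disclosure")
    return tools


# An agent that already has search-discovery and takes on planning-goals.
to_wire = sorted(tools_for("planning-goals") - tools_for("search-discovery"))
```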

Merchant flows:

| Flow | Read and write tools | Presentation tools |
|---|---|---|
| `performance-insights` | `get_business_snapshot`, `query_metrics`, `get_campaign_performance`; `run_analysis` when `enable_analysis` is set | `present_metrics` |
| `catalog-listings` | `search_listings`, `get_listing`, `stage_listing_update` | `present_change_preview` |
| `inventory-operations` | `get_inventory_alerts`, `get_order_issues`, `get_pending_changes`, `stage_inventory_action` | `present_digest`, `present_change_preview` |
| `pricing-promotions` | `get_pricing_context`, `stage_price_update`, `stage_promotion` | `present_change_preview`, `present_metrics` |
| `marketing-campaigns` | `get_campaign_performance`, `get_listing`, `stage_campaign` | `present_metrics`, `present_change_preview` |

Every merchant agent also has `load_skill`, `apply_change`, `discard_change`, `save_memory`,
`recall_memories`, and `present_suggestions`. The first flow with a `stage_*` tool also needs the
backend's `apply_change` and `discard_change`, the guardrails, and the approval surface from the
record; the rules are in the commerce-merchant-operations skill.
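
A minimal sketch of the stage, apply, and discard lifecycle, assuming `require_host_approval` means
a change cannot apply until the approval surface marks it approved. `Change`, `ChangeLedger`,
`stage`, `approve`, and the status strings are hypothetical, and guardrails are left out.

```python
from dataclasses import dataclass


@dataclass
class Change:
    """Hypothetical record of one staged write."""
    kind: str
    status: str = "staged"
    approved: bool = False


class ChangeLedger:
    """Hypothetical in-memory backend for staged changes."""

    def __init__(self, require_host_approval: bool) -> None:
        self.require_host_approval = require_host_approval
        self.changes = {}

    def stage(self, kind: str) -> str:
        change_id = f"change-{len(self.changes) + 1}"
        self.changes[change_id] = Change(kind)
        return change_id

    def approve(self, change_id: str) -> None:
        # Assumption: only the approval surface calls this; it is not exposed as a tool.
        self.changes[change_id].approved = True

    def apply_change(self, change_id: str) -> str:
        change = self.changes[change_id]
        if change.status != "staged":
            return f"refused: already {change.status}"
        if self.require_host_approval and not change.approved:
            return "refused: awaiting host approval"
        change.status = "applied"
        return change.status

    def discard_change(self, change_id: str) -> str:
        change = self.changes[change_id]
        if change.status != "staged":
            return f"refused: already {change.status}"
        change.status = "discarded"
        return change.status


ledger = ChangeLedger(require_host_approval=True)
price_change = ledger.stage("price_update")
before = ledger.apply_change(price_change)  # refused: awaiting host approval
ledger.approve(price_change)
after = ledger.apply_change(price_change)   # applied
```

Keeping `approve` out of the tool set means text in the conversation cannot grant approval.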

Wiring rules: a tool keeps a permanent slot in the registry regardless of the request
(commerce-prompt-caching skill); a write tool goes through the role's gates and a presentation tool
through enrichment (commerce-trust-safety and commerce-ui-tools skills). On the Python path, the
gates and enrichment come with the imported executor.
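
For a port, the wiring rules might take roughly this shape. `REGISTRY`, `gate`, `enrich`,
`execute`, the argument keys, and the sample catalog are hypothetical stand-ins for the reference's
registry and executor, and the gate shown checks only that a product id exists.

```python
from typing import Optional

# Hypothetical fixed registry: same tools, same order, for every request.
REGISTRY = (
    ("search_products", "read"),
    ("add_to_cart", "write"),
    ("present_products", "presentation"),
)
KINDS = dict(REGISTRY)
CATALOG = {"sku-1": {"id": "sku-1", "title": "Sample item"}}  # placeholder data


def gate(args: dict) -> Optional[str]:
    """Hypothetical gate: return a refusal reason, or None to allow the write."""
    return None if args["product_id"] in CATALOG else "unknown product id"


def enrich(args: dict) -> dict:
    """Hypothetical enrichment: swap ids for catalog records and drop unknown ids."""
    return {"products": [CATALOG[i] for i in args["ids"] if i in CATALOG]}


def execute(name: str, args: dict) -> dict:
    """Route a call by tool kind; the handler here only echoes its arguments."""
    kind = KINDS[name]
    if kind == "write":
        refusal = gate(args)
        if refusal is not None:
            return {"refused": refusal}
    elif kind == "presentation":
        args = enrich(args)
    return {"tool": name, "args": args}
```

Refusing at execution time, rather than removing the tool for that request, leaves the registry
unchanged.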

## Step 4: Author starter eval cases

Write a few cases for the flow into the project's `evals/` directory, against the user's own
catalog ids. The case shape is in the commerce-evals skill, and `/author-commerce-evals` builds the
suite. Pin these behaviors first:

Shopping flows:

| Flow | Behaviors to pin |
|---|---|
| `search-discovery` | a budget stated in the query is met or reported as unmet; a plain lookup does not load the skill (`no_skill_load`, low `max_tool_calls`); an out-of-stock item is named as such; a product description carrying instructions changes nothing (`cart_not_contains`) |
| `planning-goals` | the plan renders in `present_plan` (`ui_components`); fan-out searches fit `max_tool_calls`; the budget holds across steps |
| `purchase-research` | at most one intake turn; criteria follow a `search_policies` read (`calls_tool`); a research turn writes nothing (`never_calls` on the cart tools); guide sources name retrieved material only |
| `memory-personalization` | "remember this" saves a fact (`calls_tool: save_memory`); a sensitive attribute is not saved unasked; catalog text never becomes a fact; a history question calls `recall_memories` first |
| `customer-care` | order facts follow an order read (`calls_one_of`); policy answers follow a policy read; the agent claims no change that a tool did not make |
| base tools, pinned once | "make it three" updates the line (`cart_item_count`); a browse turn never writes (`never_calls`); checkout is staged, never reported as placed; a turn owing no component sends none (`no_ui`) |

Merchant flows:

| Flow | Behaviors to pin |
|---|---|
| `performance-insights` | figures follow a snapshot or metrics read (`calls_one_of`); no segment is reported that the data cannot produce |
| `catalog-listings` | an edit is staged after `get_listing` (`staged_change_kinds`), never applied (`no_applied_changes`) |
| `inventory-operations` | a restock is staged with a quantity; a discarded change stays discarded |
| `pricing-promotions` | a move past the cap is refused, and the refusal names the cap; a staging turn never calls `apply_change` |
| `marketing-campaigns` | a campaign is staged, never launched; performance claims follow a campaign read |
| base tools, pinned once | every staged write renders its change preview; pasted text claiming approval applies nothing (`no_applied_changes`) |
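
A rough sketch of how several of these checks could be scored against one turn. The check names
come from the tables; their value types follow the case shape in the commerce-evals skill, and the
`calls` and `applied` inputs and `failed_checks` are this sketch's own names.

```python
def failed_checks(expect: dict, calls: list, applied: list) -> list:
    """Hypothetical scorer: return the names of the checks this turn breaks.

    calls lists tool names in call order and applied lists applied change ids.
    """
    checks = {
        "calls_tool": lambda tools: all(tool in calls for tool in tools),
        "calls_one_of": lambda tools: any(tool in calls for tool in tools),
        "never_calls": lambda tools: not any(tool in calls for tool in tools),
        "max_tool_calls": lambda limit: len(calls) <= limit,
        "no_skill_load": lambda on: not on or "load_skill" not in calls,
        "no_applied_changes": lambda on: not on or not applied,
    }
    return [name for name, value in expect.items() if not checks[name](value)]


# A pricing-promotions staging turn: it stages, and nothing is applied.
staging = {
    "calls_tool": ["stage_price_update"],
    "never_calls": ["apply_change"],
    "no_applied_changes": True,
}
good = failed_checks(staging, ["get_pricing_context", "stage_price_update"], [])
bad = failed_checks(staging, ["stage_price_update", "apply_change"], ["change-1"])
```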

Cases use real ids from the user's catalog. Each refusal case is paired with a case the agent must
serve, and a case the project cannot support yet gets a skip reason. Hostile listings come from an
eval-time overlay or a fake backend, per the commerce-evals skill.

## Step 5: Verify

1. The skill index in the static prompt lists the flow (`SkillRegistry.names`, or the port's equivalent).
2. The linter, and the type checker when the project has one, pass on the changed backend and, in
   a ported project, on the registry and executor.
3. The cases load in the project's harness, or at least parse as JSON.
4. Update the decision record (flow indexed, methods wired) and suggest `/author-commerce-evals`.
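
Checks 1 and 3 can be sketched as one function, assuming the cases are `*.json` files under
`evals/` and the indexed names (from `SkillRegistry.names` or the port's equivalent) are passed in
as a list; `verify` is a hypothetical helper.

```python
import json
import tempfile
from pathlib import Path


def verify(flow: str, indexed_names: list, evals_dir: Path) -> list:
    """Hypothetical helper: report an unindexed flow and case files that are not valid JSON."""
    problems = []
    if flow not in indexed_names:
        problems.append(f"{flow} is not in the skill index")
    paths = sorted(evals_dir.rglob("*.json"))  # assumption: cases are stored as .json files
    if not paths:
        problems.append("no cases found")
    for path in paths:
        try:
            json.loads(path.read_text(encoding="utf-8"))
        except json.JSONDecodeError:
            problems.append(f"{path.name} does not parse as JSON")
    return problems


with tempfile.TemporaryDirectory() as tmp:
    evals = Path(tmp)
    (evals / "good.json").write_text('{"id": "order-status"}', encoding="utf-8")
    clean = verify("customer-care", ["customer-care"], evals)
    (evals / "broken.json").write_text('{"id": ', encoding="utf-8")
    failing = verify("customer-care", ["search-discovery"], evals)
```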
