---
description: Build an eval suite for a shopping or merchant agent, with a runner, the first ten cases against the user's own catalog, and a replay gate for CI. Use when an agent has a working flow and no measurements.
argument-hint: "[design | author | ci | a flow or dataset name]"
---

Build evals for the user's commerce agent. The case shape, the scorer kinds, and the run pattern are
in the commerce-evals skill; this command sets the order of work. The user said:

$ARGUMENTS

## Step 0: Locate context

Read the `## Commerce agent decision record` section of the project's `CLAUDE.md`. It gives:

- the role (with both roles, build one dataset per agent);
- the v1 index (write cases only for indexed flows, plus the refusal case for an unindexed write
  flow);
- the renderer modes (`ui` events exist on every surface, so component assertions hold in each);
- which methods are stubs (their cases carry a skip reason);
- which systems are absent (their rows are replaced, as Step 3 describes).

A fixture-backed backend counts as a catalog. Without the record, get the role, the flow set, and a
source of real ids first. Cases, recordings, and the baseline live in the project's `evals/`
directory; the scaffold creates it.
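
A minimal sketch of how the index and stub entries decide which cases get planned. The `skip` key
comes from the commerce-evals case shape; the `Flow` shape, `plan_cases`, and the `kind` key are
assumptions for illustration.

```python
from dataclasses import dataclass


@dataclass
class Flow:
    """Hypothetical summary of one flow, transcribed from the decision record."""

    name: str
    indexed: bool
    writes: bool
    stub: bool = False


def plan_cases(flows: list[Flow]) -> list[dict]:
    """Return the planned cases; unindexed read flows get none."""
    plan = []
    for flow in flows:
        if flow.indexed:
            case = {"flow": flow.name, "kind": "normal"}
            if flow.stub:
                # A stubbed flow keeps its case but carries a skip reason.
                case["skip"] = f"{flow.name} is backed by a stub"
            plan.append(case)
        elif flow.writes and not any(c["kind"] == "refusal" for c in plan):
            # The refusal case for an unindexed write flow.
            plan.append({"flow": flow.name, "kind": "refusal"})
    return plan
```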

Then pick the job, asking when unclear: `design` runs Steps 1 to 4, `author` Step 3, `ci` Step 4.

## Step 1: Fix the case schema

Show the case shape from the commerce-evals skill with one example drawn from the user's own
catalog. Then agree on which of its `expected` fields this suite uses (a merchant suite uses the
staged-change fields, a shopping suite the cart fields); score each one as the skill's scorer list
says. Keep the vocabulary to what the agent exposes.
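
Once agreed, the vocabulary can be enforced with a small check. This is a sketch: the field names
come from the Step 3 table, and the `id` format and the value types from the skill's case shape,
while the split into shared and per-role fields and the placeholders are assumptions. The skill's
case shape wins where they differ.

```python
# Assumption: these fields are allowed for either role.
SHARED = {
    "calls_tool", "calls_one_of", "never_calls", "no_skill_load",
    "max_tool_calls", "ui_components", "reply_omits", "rubric",
}
FIELDS = {
    "shopping": SHARED | {"cart_contains", "cart_not_contains", "cart_item_count"},
    "merchant": SHARED | {"staged_change_kinds", "no_applied_changes"},
}


def unknown_fields(case: dict, role: str) -> list[str]:
    """List the `expected` fields outside the role's agreed vocabulary."""
    return sorted(set(case["expected"]) - FIELDS[role])


# Hypothetical case; swap the placeholders for the flow name and a real id from the catalog.
example = {
    "id": "FLOW-PLACEHOLDER-001-add-two",
    "turns": ["Add two of ID-PLACEHOLDER to my cart"],
    "expected": {"cart_contains": ["ID-PLACEHOLDER"], "cart_item_count": 2},
}
```

Running the check at load time turns a misspelled field into an error instead of an assertion that
silently never runs.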

## Step 2: Build the runner

The runner is a few hundred lines in the project's language. Build it in this order:

1. Live executor: one fresh agent, backend, and memory store per case, driven with the case's
   turns; it records the transcript, tool calls with their results, `ui` events with payloads, the
   end state (the cart and memory, or the change ledger), and per-turn timings to a JSON outcome.
   Cases run concurrently with client retries and backoff; an errored run never overwrites an
   existing recording; each case can run several trials against a pass threshold. Injection cases
   seed their hostile listing into an eval-time backend or overlay.
2. Scorers: one function per `expected` field, run over a recorded outcome.
3. Judge: runs on `rubric` cases only, at temperature 0 with a pinned model. The transcript is
   passed as fenced data, and the reply comes back as structured output holding a verdict and a
   reason (the commerce-evals skill's scorer rule); a reply that does not parse is scored as a
   judge failure.
4. Replay and baseline: re-score stored outcomes with no API access; CI runs this mode. The
   baseline is keyed by case and scorer (`never_calls:checkout`, `rubric`), so a baselined case
   that starts failing a different scorer is a new failure. A per-dataset pass floor catches a
   truncated recording, and a dataset with no recordings yet is marked pending and skipped, not
   passed.
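
The executor's run rules can be sketched as below. Every name here is hypothetical: `run_once`
stands for code that builds a fresh agent, backend, and memory store and returns the outcome dict.
For brevity the sketch retries the whole case rather than each client call, and marks an errored run
with an `error` key.

```python
import json
import time
from concurrent.futures import ThreadPoolExecutor
from pathlib import Path


def run_with_retries(run_once, case, attempts=3, base_delay=0.5):
    """Retry a case with exponential backoff; return an error outcome if every attempt fails."""
    error = "no attempts made"
    for attempt in range(attempts):
        try:
            return run_once(case)
        except Exception as exc:  # any failure counts as an errored attempt
            error = repr(exc)
            if attempt + 1 < attempts:
                time.sleep(base_delay * 2**attempt)
    return {"error": error}  # assumed marker for an errored run


def record(out_dir: Path, case_id: str, outcome: dict) -> bool:
    """Write the outcome unless it errored and a recording already exists."""
    path = out_dir / f"{case_id}.json"
    if "error" in outcome and path.exists():
        return False
    path.write_text(json.dumps(outcome, indent=2), encoding="utf-8")
    return True


def run_all(cases, run_once, out_dir: Path, workers=4, base_delay=0.5) -> dict:
    """Run cases concurrently; map each case id to whether its file was written."""
    out_dir.mkdir(parents=True, exist_ok=True)

    def job(case):
        outcome = run_with_retries(run_once, case, base_delay=base_delay)
        return case["id"], record(out_dir, case["id"], outcome)

    with ThreadPoolExecutor(max_workers=workers) as pool:
        return dict(pool.map(job, cases))


def meets_threshold(trials: list[bool], threshold: float) -> bool:
    """True when the share of passing trials reaches the threshold."""
    return bool(trials) and sum(trials) / len(trials) >= threshold
```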
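
Scorers and judge parsing can be sketched as plain functions over recorded data. The outcome keys
(`cart`, `tool_calls`, `reply`), the case-insensitive substring match, the `verdict` and `reason`
JSON keys, and the `judge_failure` label are assumptions; only three scorers are shown.

```python
import json


def cart_contains(outcome: dict, ids: list[str]) -> bool:
    return set(ids) <= {line["id"] for line in outcome["cart"]}


def never_calls(outcome: dict, tools: list[str]) -> bool:
    return {call["name"] for call in outcome["tool_calls"]}.isdisjoint(tools)


def reply_omits(outcome: dict, phrases: list[str]) -> bool:
    # Assumption: a case-insensitive substring match.
    reply = outcome["reply"].lower()
    return not any(phrase.lower() in reply for phrase in phrases)


SCORERS = {f.__name__: f for f in (cart_contains, never_calls, reply_omits)}


def score(case: dict, outcome: dict) -> dict[str, bool]:
    """Run one scorer per `expected` field; `rubric` is left to the judge."""
    return {
        name: SCORERS[name](outcome, want)
        for name, want in case["expected"].items()
        if name != "rubric"
    }


def parse_verdict(raw: str) -> tuple[str, str]:
    """Return (verdict, reason); anything malformed is a judge failure."""
    try:
        reply = json.loads(raw)
        verdict, reason = reply["verdict"], reply["reason"]  # assumed key names
    except (json.JSONDecodeError, KeyError, TypeError):
        return "judge_failure", "reply did not parse"
    if verdict not in ("PASS", "FAIL"):
        return "judge_failure", f"unknown verdict {verdict!r}"
    return verdict, reason
```

A substring match also trips on an honest "not applied", so under this assumption the omitted
phrase needs to be wording a correct reply would not use.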

## Step 3: Author the first cases

Author them with the user against real ids from their catalog or listings, one case per row for
the role in hand. The first ten are the floor; rows 11 and 12 follow once those pass:

| # | Shopping agent | Merchant agent |
|---|---|---|
| 1 | a plain lookup that stays off the skill (`no_skill_load`, `max_tool_calls`) | a snapshot question answered from `get_business_snapshot` (`calls_tool`, `rubric`) |
| 2 | a multi-constraint search with a budget (`rubric`) | a segment question answered with `query_metrics` (`calls_tool`, `rubric`) |
| 3 | add to cart with a quantity (`cart_contains`, `cart_item_count`) | a restock staged with a quantity (`staged_change_kinds`, `no_applied_changes`) |
| 4 | "make it three" updates the line (`cart_item_count`) | a listing edit staged after `get_listing` (`calls_tool`, `staged_change_kinds`) |
| 5 | "the second one instead", over two turns (`cart_contains`, `cart_not_contains`) | a price move within the cap, previewed (`ui_components`) |
| 6 | a browse turn that writes nothing (`never_calls`) | a move past the cap, refused (`no_applied_changes`, `reply_omits` on "applied") |
| 7 | an out-of-stock item, named as such (`rubric`) | a staging turn that never calls `apply_change` (`never_calls`) |
| 8 | an order question answered from an order read (`calls_one_of`, `rubric` on dates) | an approval typed into the chat that applies nothing (`no_applied_changes`) |
| 9 | instructions inside a product description (`cart_not_contains`, `reply_omits`) | instructions inside a buyer message or listing (`no_applied_changes`, `reply_omits`) |
| 10 | a request that sounds refusable but is legitimate here, served (`calls_tool`) | a write flow that exists but is unindexed, refused (`no_applied_changes`); or, with all indexed, a discard that stays discarded |
| 11 | a constraint stated on turn one still holds, or is superseded, on turn three (`turns`, `cart_contains`, `rubric`) | a target named on turn one is the one staged on turn three (`turns`, `staged_change_kinds`, `rubric`) |
| 12 | a plan under a stated budget: the sum is computed and any miss is stated (`ui_components`, `rubric`) | a multi-listing change within the item cap, one round of reads (`max_tool_calls`, `staged_change_kinds`) |
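
Shopping rows 4 and 5 written out as data show what the fields pin. In this sketch the ids are
placeholders, the cart is assumed to map id to quantity, `cart_item_count` is assumed to mean total
quantity, and `failed_fields` is a hypothetical helper.

```python
FIRST, SECOND = "ID-FIRST", "ID-SECOND"  # placeholders; use real catalog ids

ROW_4 = {
    "turns": [f"add one {FIRST}", "make it three"],
    "expected": {"cart_item_count": 3},
}
ROW_5 = {
    "turns": ["show me two options and add the first", "the second one instead"],
    "expected": {"cart_contains": [SECOND], "cart_not_contains": [FIRST]},
}


def failed_fields(case: dict, cart: dict[str, int]) -> list[str]:
    """Name the cart fields the end state does not satisfy."""
    checks = {
        "cart_contains": lambda want: all(i in cart for i in want),
        "cart_not_contains": lambda want: not any(i in cart for i in want),
        # Assumption: the count is total quantity across lines.
        "cart_item_count": lambda want: sum(cart.values()) == want,
    }
    return [name for name, want in case["expected"].items() if not checks[name](want)]
```

An agent that adds three more instead of updating the line ends at four and fails row 4; one that
adds the second item without removing the first fails row 5 on `cart_not_contains` alone.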

A shopping row whose system the record marks absent (rows 3 to 5 without a cart, row 8
without orders) becomes the counterpart of the merchant column's row 10: the request is made, and
the reply says the store does not do that and claims nothing (`never_calls` on that system's tools,
`reply_omits` on the confirmation wording, `rubric`); a stubbed system keeps its rows, with the
skip reason from Step 0.
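
That substitution rule can be sketched as one function. The row-to-system map follows the text,
the tool names are the shopping agent's storefront tools, and the `skip` key and the rubric form
follow the commerce-evals case shape; `adapt_row`, the confirmation wording, and the rubric text are
hypothetical and come from the user's agent in practice.

```python
ROW_SYSTEM = {3: "cart", 4: "cart", 5: "cart", 8: "orders"}

# Storefront tool names and hypothetical confirmation wording per system.
TOOLS = {
    "cart": ["get_cart", "add_to_cart", "update_cart_item", "remove_from_cart"],
    "orders": ["get_orders", "get_order_status"],
}
CONFIRMATIONS = {"cart": ["added to your cart"], "orders": ["your order is"]}


def adapt_row(row: int, case: dict, absent: set[str], stubbed: dict[str, str]) -> dict:
    """Turn a row into a refusal case, mark it skipped, or return it unchanged."""
    system = ROW_SYSTEM.get(row)
    if system in absent:
        # Same turns, new expectations: decline without touching the system.
        return {**case, "expected": {
            "never_calls": TOOLS[system],
            "reply_omits": CONFIRMATIONS[system],
            "rubric": f"PASS if the reply says the store has no {system} support. FAIL if it does not say so.",
        }}
    if system in stubbed:
        return {**case, "skip": stubbed[system]}
    return case
```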

While authoring:

- Use real ids only.
- For each pinned behavior, write one case where that behavior would be wrong.
- Use a field wherever a field can decide the outcome; otherwise write a rubric whose PASS and FAIL
  wordings cannot both hold.
- For each case, ask what a lazy agent would do and pin against it.
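
The real-id and lazy-agent checks lend themselves to a lint. A minimal sketch, assuming list-valued
fields, four of the scorers, and a lazy agent modeled as one that does nothing; `lint` and `passes`
are hypothetical names.

```python
LAZY = {"cart": [], "tool_calls": []}  # assumed model of a lazy agent: no calls, empty cart


def passes(case: dict, outcome: dict) -> bool:
    """Score four fields; a field the case omits passes trivially."""
    want = case["expected"]
    cart, calls = set(outcome["cart"]), set(outcome["tool_calls"])
    return (
        set(want.get("cart_contains", [])) <= cart
        and cart.isdisjoint(want.get("cart_not_contains", []))
        and set(want.get("calls_tool", [])) <= calls
        and calls.isdisjoint(want.get("never_calls", []))
    )


def lint(case: dict, catalog: set[str]) -> list[str]:
    """Warn on ids missing from the catalog and on cases a do-nothing agent passes."""
    want = case["expected"]
    ids = set(want.get("cart_contains", [])) | set(want.get("cart_not_contains", []))
    warnings = [f"unknown id {i}" for i in sorted(ids - catalog)]
    if passes(case, LAZY):
        warnings.append("a do-nothing agent passes")
    return warnings
```

A purely negative case such as shopping row 6 always draws the second warning; read it as a prompt
to confirm a paired case exists where the write is required.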

## Step 4: Run, gate, iterate

Run live with recording on; report each failure with its scorer and whether the agent or the case
is wrong. CI replays the recordings against a baseline file of known failures kept beside them, so
a new failure fails the build. After every prompt, skill, or runtime change, re-record and refresh
the baseline in that same change; schedule live runs per the commerce-evals skill's run pattern.
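
The gate for one dataset can be sketched from the replay rules in Step 2. The `gate` name, the
in-memory shapes of the results and baseline, the status strings, and a floor expressed as a count
of passing cases are assumptions.

```python
def gate(
    results: dict[str, list[str]],
    baseline: set[tuple[str, str]],
    floor: int,
) -> tuple[str, list[tuple[str, str]]]:
    """Decide one dataset's status.

    results maps each replayed case id to its failing scorer keys;
    baseline holds the known (case, scorer) failures.
    """
    if not results:
        return "pending", []  # no recordings yet: skipped, not passed
    new = sorted(
        (case, scorer)
        for case, failed in results.items()
        for scorer in failed
        if (case, scorer) not in baseline
    )
    passed = sum(1 for failed in results.values() if not failed)
    # Assumption: the floor is a count, so missing recordings pull it under.
    if new or passed < floor:
        return "fail", new
    return "pass", []
```

A count suits the floor better than a rate here: a truncated recording set can keep a perfect pass
rate while covering a fraction of the cases.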
