---
description: Map a shopping or merchant agent the user already runs or is building, compare it with the reference row by row, and convert the rows the user picks. Use when an existing commerce agent, assistant, or chatbot is to be reviewed, or its latency, cost, UI, or safety brought in line, rather than a new one started.
argument-hint: "[where the agent's code is, and what prompted the review, if known]"
---

Review the user's commerce agent against the `anthropics/commerce-agents` reference. The user said:

$ARGUMENTS

Steps 1 to 3 map the agent, write the decision record, and produce the conversion table; a review
alone ends there. Step 4 converts the rows the user picks. Without an agent to read, stop and
suggest `/scaffold-commerce-agent`.

## Step 1: Map the agent

The reference is the current repo when `shopping-agent/core/shopping_agent/backend.py` exists,
else a clone of it. The agent is the path in $ARGUMENTS, else the code that builds the model request.
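
A minimal sketch of the reference lookup. Only the marker path comes from the text above; the
`find_reference` helper and its `clone_dir` argument are hypothetical, and the clone is assumed to
exist already.

```python
from pathlib import Path

# The file whose presence marks the current repo as the reference.
MARKER = Path("shopping-agent/core/shopping_agent/backend.py")


def find_reference(repo_root: Path, clone_dir: Path) -> Path:
    """Hypothetical helper: the repo itself when it holds the marker, else the clone."""
    # Assumption: clone_dir already holds a clone of the reference.
    return repo_root if (repo_root / MARKER).is_file() else clone_dir
```
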
Fill in one line per row below, citing the file and line that shows it; the comparison waits for Step 3.

| Row | What to find |
|---|---|
| Loop | Who owns a conversation: one model, a router in front, or a hand-off; what state crosses a hop |
| Rules | Where each rule lives: system text, per-request template, retrieved document, or tool description; how a procedure reaches the model |
| Tools | The list; what each returns, reshaped or passed through; whether any places an order, charges, or applies a change |
| Request | Which of system text, tools, and messages vary within a conversation; where the cache marks are; what turn two's usage reports |
| Content | What catalog, review, policy, message, memory, or web text reaches the model; what is done to it first |
| Writes | What id a write accepts and what caps it; on a merchant agent, who applies a change and how the code knows |
| Figures | What ties a policy answer, an order fact, or a metric to a read: a prompt sentence or code |
| UI | How a component reaches the frontend: parsed text, structured output, or a tool call; who fills its values |
| Sessions | Where the principal is bound; what a request carries; what is kept between requests and where; what is remembered across sessions and what filters it |
| Evals | What runs before a prompt or tool change ships, and what it grades |
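
One way to fill in the Request row is to capture the request bodies of turns one and two and compare
them. A minimal sketch, assuming the bodies are dicts with `system`, `tools`, and `messages` keys and
that cache marks are `cache_control` fields, as in the Anthropic Messages API; the helper names are
hypothetical.

```python
import json


def without_marks(value):
    """Drop cache marks so that a mark moving between turns does not count as a change."""
    if isinstance(value, dict):
        # Assumption: a cache mark is a "cache_control" key.
        return {k: without_marks(v) for k, v in value.items() if k != "cache_control"}
    if isinstance(value, list):
        return [without_marks(v) for v in value]
    return value


def dump(value) -> str:
    # Keys are left unsorted on purpose: a reordered schema counts as a change.
    return json.dumps(without_marks(value))


def request_row(turn_one: dict, turn_two: dict) -> dict:
    """Hypothetical helper: report which parts of the request vary between two turns."""
    earlier = turn_one["messages"]
    return {
        "system_varies": dump(turn_one["system"]) != dump(turn_two["system"]),
        "tools_vary": dump(turn_one["tools"]) != dump(turn_two["tools"]),
        # Append-only history keeps turn one's messages as an unchanged prefix.
        "history_rewritten": dump(earlier) != dump(turn_two["messages"][: len(earlier)]),
    }
```

Any `True` in the result points at the code to cite in the row.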

Present the map in chat before going on.

## Step 2: Write the record

Write the map into the project's `CLAUDE.md` under `## Commerce agent decision record`, with the
fields `/scaffold-commerce-agent` writes: role, language, path and shell, systems behind each
backend method, identity and credentials, sessions, marketplace posture, surfaces and renderer
modes, checkout handoff (shopping), approval surface and `require_host_approval` (merchant),
flows covered, and memory. `/add-commerce-flow` and `/author-commerce-evals` read this record. Record the auth
mechanism, never a credential.
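
A minimal sketch of writing the section without disturbing the rest of `CLAUDE.md`. The heading is
the one named above; the `upsert_record` helper, the bullet-per-field layout, and the sample values
are assumptions, so match whatever layout `/scaffold-commerce-agent` writes.

```python
HEADING = "## Commerce agent decision record"


def upsert_record(text: str, fields: dict) -> str:
    """Hypothetical helper: replace the record section, or append it when absent."""
    # Assumption: one bullet per field.
    section = [HEADING, ""] + [f"- {name}: {value}" for name, value in fields.items()] + [""]
    lines = text.splitlines()
    if HEADING in lines:
        start = lines.index(HEADING)
        # The section ends at the next heading of the same or a higher level.
        # Assumption: no fenced code inside the section has a line starting with "# ".
        end = next(
            (i for i in range(start + 1, len(lines)) if lines[i].startswith(("# ", "## "))),
            len(lines),
        )
        lines = lines[:start] + section + lines[end:]
    else:
        lines = lines + [""] + section
    return "\n".join(lines).rstrip("\n") + "\n"


# Illustrative values: the auth mechanism is named, no secret is written.
updated = upsert_record("# Project\n", {"role": "shopping", "identity": "session cookie"})
```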

## Step 3: The conversion table

Write one line per map row: the matching pattern from the table below, plus what the change touches
in this agent. A row that already matches the reference says so. The patterns:

| Found | Reference | Skill; module |
|---|---|---|
| A router or one agent per domain | One model per conversation; procedures as skills | commerce-architecture; `stream_turn` in the role's `orchestrator.py`, `SkillRegistry` in `commerce_common/skills.py`, the role's `skills/` |
| A rule that applies on most turns kept in a skill; a single tool's rule kept in the prompt | Each rule at the layer matching how often it applies | commerce-architecture, the layer table; `build_static_system` in the role's `prompt.py`, `build_tools` in `tools/registry.py` |
| Thin tools; results passed through | One method per system, typed results; nothing charges | commerce-architecture; the role's `backend.py`, `tools/registry.py` |
| System text or tools built per request; no cache reads on turn two | Static text and tools built once per process; a context message per turn; append-only history; three cache marks | commerce-prompt-caching; `commerce_common/prompt_assembly.py`, `build_dynamic_context` in the role's `prompt.py`, the byte test in `tests/test_role_registries.py` |
| Third-party text read as-is | Sanitized, fenced, capped | commerce-trust-safety 1–4; `Fence` in `commerce_common/fencing.py`, the role's `fencing.py` |
| A write takes any id; caps in prompt text | Seen ids, caps, and a lock in code; held calls name the gate | commerce-trust-safety 5–9 and 16; the role's `gates.py`, the state model in `types.py` |
| Figures, terms, or order facts stated without a read | A prompt rule ties each to a tool result in this conversation; eval cases grade it | `build_static_system` in the role's `prompt.py`; commerce-evals |
| Components parsed out of text | A tool per component, filled on the server, one `ui` event each | commerce-ui-tools; `commerce_common/presentation.py`, the role's `enrichment.py` and `tools/presentation.py`, `examples/web-shared/protocol.ts` |
| A user id in the request; state rebuilt per request | Principal bound at session start; state saved with the session | commerce-trust-safety 8 and 10; `examples/demo_common/sessions.py` |
| Facts remembered without a filter | Schema-validated facts through one write filter | commerce-trust-safety 12–15; `commerce_common/memory.py` |
| Merchant writes applied by the model | Staged; checked against guardrails; applied on the host's approval mark | commerce-merchant-operations; `merchant_agent/changes.py`, `merchant_agent/gates.py` |
| No suite, or whole-conversation cases | Constructed state, one turn, code graders, a replay gate | commerce-evals; `/author-commerce-evals` |
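
What "sanitized, fenced, capped" can look like for third-party text, as a minimal sketch rather than
the reference's `Fence`. The `fence` function, the `untrusted` tag, and the cap value are assumptions.

```python
import html
import unicodedata


def fence(text: str, source: str, cap: int = 2000) -> str:
    """Hypothetical stand-in for the reference's Fence; tag name and cap are assumed."""
    # Sanitize: drop Unicode "C" category characters (controls, zero-width
    # format characters, and similar), keeping newlines and tabs.
    clean = "".join(
        ch for ch in text if ch in "\n\t" or not unicodedata.category(ch).startswith("C")
    )
    # Cap before escaping so that an entity is never cut in half.
    clean = clean[:cap]
    # Escape angle brackets so the text cannot close the fence around it.
    body = html.escape(clean, quote=False)
    return f'<untrusted source="{html.escape(source)}">\n{body}\n</untrusted>'
```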
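
The write pattern (seen ids, caps, and a lock in code, with held calls naming the gate) might look
like this minimal sketch. `CartGate`, its methods, the gate names, and the result shape are
hypothetical; the role's `gates.py` is the version to convert to.

```python
import threading


class CartGate:
    """Hypothetical gate: a write needs a seen id and must stay within the cap."""

    def __init__(self, max_quantity: int):
        self._max_quantity = max_quantity
        self._seen = set()
        self._cart = {}
        self._lock = threading.Lock()

    def record_read(self, item_ids) -> None:
        """Call from read tools with the ids they returned in this conversation."""
        with self._lock:
            self._seen.update(item_ids)

    def add(self, item_id: str, quantity: int) -> dict:
        # The lock makes check and write one step, so parallel calls cannot both pass the cap.
        with self._lock:
            if item_id not in self._seen:
                return {"status": "held", "gate": "seen_id"}  # assumed gate name
            total = self._cart.get(item_id, 0) + quantity
            if quantity < 1 or total > self._max_quantity:
                return {"status": "held", "gate": "quantity_cap"}  # assumed gate name
            self._cart[item_id] = total
            return {"status": "ok", "quantity": total}
```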
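
For merchant writes, a minimal sketch of staging a change, checking a guardrail, and applying only
after the host approves. `PriceChanges`, the price-drop guardrail, and every method name are
assumptions for illustration, not the API of `merchant_agent/changes.py`.

```python
class PriceChanges:
    """Hypothetical staging area for price changes, in integer cents."""

    def __init__(self, prices: dict, max_drop_percent: int):
        self.prices = prices
        self._max_drop_percent = max_drop_percent  # assumed guardrail
        self._staged = {}
        self._approved = set()

    def stage(self, change_id: str, sku: str, new_cents: int) -> str:
        """Exposed to the model as a tool."""
        old_cents = self.prices[sku]
        if (old_cents - new_cents) * 100 > old_cents * self._max_drop_percent:
            return "held: max_drop"
        self._staged[change_id] = (sku, new_cents)
        self._approved.discard(change_id)  # a restaged change needs a fresh approval
        return "staged"

    def host_approve(self, change_id: str) -> None:
        """Called by the host's approval surface, never by a tool."""
        if change_id in self._staged:
            self._approved.add(change_id)

    def apply(self, change_id: str) -> str:
        if change_id not in self._approved:
            return "held: host_approval"
        sku, new_cents = self._staged.pop(change_id)
        self._approved.remove(change_id)
        self.prices[sku] = new_cents
        return "applied"
```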

Order the rows: the evals row comes first when it applies, since it measures the rest; the request
row comes early, because it is config and assembly code and shows in the next turn's usage; the
loop row is the largest and comes last. Present the table and stop; ask which rows to convert.
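
The ordering rule as a minimal sketch. Row names come from the Step 1 map; reading "early" as second
place and leaving the other rows in map order are assumptions, and `order_rows` is hypothetical.

```python
# Assumption: "early" means directly after Evals.
RANK = {"Evals": 0, "Request": 1, "Loop": 3}


def order_rows(rows: list) -> list:
    """Hypothetical helper; sorted() is stable, so unranked rows keep their map order."""
    return sorted(rows, key=lambda row: RANK.get(row, 2))


print(order_rows(["Loop", "Tools", "Request", "UI", "Evals"]))
# ['Evals', 'Request', 'Tools', 'UI', 'Loop']
```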

## Step 4: Convert a row

Before the first code row, the agent's existing service calls become a `StorefrontBackend` or
`MerchantBackend` subclass; that lets the rows land one at a time. In Python, a row's module is
imported from the reference package and the agent's own version is retired; in another language it
is ported under the same name, as `/scaffold-commerce-agent` lays out. Skills are copied unchanged.
After each row, run the eval suite, confirm that turn two shows cache reads (commerce-prompt-caching
says where), and update the record. A flow the agent lacks is added with `/add-commerce-flow`.
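
A minimal sketch of wrapping an existing service call in a backend subclass. The base class here is a
stand-in: `BackendStandIn`, `search_products`, `ProductStandIn`, and the legacy payload keys are all
hypothetical, and the real methods are in the role's `backend.py` and the result types in its `types.py`.

```python
from typing import Callable, NamedTuple


class ProductStandIn(NamedTuple):
    """Hypothetical typed result."""
    id: str
    title: str
    price_cents: int


class BackendStandIn:
    """Stand-in for StorefrontBackend; the method name is assumed."""

    def search_products(self, query: str) -> list:
        raise NotImplementedError


class ExistingServicesBackend(BackendStandIn):
    def __init__(self, legacy_search: Callable[[str], list]):
        # The agent's current service call is reused unchanged.
        self._legacy_search = legacy_search

    def search_products(self, query: str) -> list:
        # Reshape the raw payload (assumed keys) and drop fields the model does not need.
        return [
            ProductStandIn(id=row["sku"], title=row["name"], price_cents=round(row["price"] * 100))
            for row in self._legacy_search(query)
        ]
```

Because the service call stays as it was, the agent keeps working while later rows move onto the
backend one at a time.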
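
The three after-row checks as a minimal sketch, assuming turn two's usage is available as a dict with
the Anthropic Messages API field `cache_read_input_tokens`; another path may report it elsewhere.
`open_checks` and its arguments are hypothetical.

```python
def open_checks(evals_passed: bool, turn_two_usage: dict, record_updated: bool) -> list:
    """Hypothetical helper: name the checks still open after converting a row."""
    # Assumption: a missing or null field means no cache read happened.
    cache_reads = turn_two_usage.get("cache_read_input_tokens") or 0
    checks = {
        "evals": evals_passed,
        "cache reads": cache_reads > 0,
        "record": record_updated,
    }
    return [name for name, passed in checks.items() if not passed]
```

An empty list means the row has landed and the next one can start.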
