---
description: Interview the user about their stack, play the plan back, and scaffold a shopping agent, a merchant agent, or both on the reference packages. Use when starting a shopping or merchant agent, assistant, or chatbot; for one that already exists, use /review-commerce-agent.
argument-hint: "[what is being built: the role and the domain, if known]"
---

Scaffold a commerce agent on the `anthropics/commerce-agents` packages. The shopping agent serves
a customer over a `StorefrontBackend`; the merchant agent serves an operator over a
`MerchantBackend`, and each of its writes is a staged change the host applies. The user said:

$ARGUMENTS

If that does not settle the role, ask for it first: the role selects what Step 1 reads and how many
times Step 3 runs.

## Step 1: Locate the reference and read it

1. The current repo is the reference when `shopping-agent/core/shopping_agent/backend.py` exists;
   otherwise use a local clone, or clone `https://github.com/anthropics/commerce-agents.git` under
   `/tmp`. Note the tag or commit for Step 2b.
2. Read these before writing code. The prototype lane (Step 2) needs only the role's `backend.py`,
   `types.py`, `config.py`, and mock, plus `docs/backends.md` and
   `examples/retail/api/agent_config.py`.
   - `commerce-common/commerce_common/__init__.py`, then `fencing.py`, `execution.py`,
     `presentation.py`, `prompt_assembly.py`, `memory.py`, and `streaming.py`;
     `examples/demo_common/host.py` and `sessions.py`; `examples/retail/api/main.py` and
     `agent_config.py`.
   - In `shopping-agent/core/shopping_agent/` or `merchant-agent/core/merchant_agent/`:
     `backend.py`, `config.py`, `prompt.py`, `tools/registry.py`, `gates.py`,
     `executor.py`, and the merchant's `changes.py`; `ShoppingAgent` or `MerchantAgent` in the
     role's `runtime-messages-api/*/orchestrator.py`; the role's five flows in `skills/`.
   - Shopping agent: `examples/demo_common/storefront.py`; `MockRetail` in
     `examples/retail/api/mock_retail.py`. Merchant agent: `examples/demo_common/merchant.py`;
     `examples/retail/api/merchant.py` and `MockRetailMerchant` in `mock_merchant.py`;
     `merchant-agent/managed-agents/scheduled-digest/run_morning_digest.py` when question 3
     answers "scheduled".
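
The lookup in item 1 can be sketched as follows. The helper names and the `/tmp/commerce-agents`
directory are hypothetical; the marker file and the URL are the ones named above.

```python
from pathlib import Path
from typing import Iterable, List, Optional

MARKER = Path("shopping-agent/core/shopping_agent/backend.py")
REPO_URL = "https://github.com/anthropics/commerce-agents.git"


def locate_reference(repo_root: Path, local_clones: Iterable[Path] = ()) -> Optional[Path]:
    """Return the first directory holding the marker file, trying the current repo first."""
    for candidate in [repo_root, *local_clones]:
        if (candidate / MARKER).is_file():
            return candidate
    return None  # Nothing local: the caller clones.


def clone_command(dest: Path = Path("/tmp/commerce-agents")) -> List[str]:
    # The directory name under /tmp is an assumption.
    return ["git", "clone", REPO_URL, str(dest)]


def ref_command(reference: Path) -> List[str]:
    # Prints the full commit hash, which Step 2b records.
    return ["git", "-C", str(reference), "rev-parse", "HEAD"]
```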

## Step 2: Interview

Ask everything in one message, prefilled from $ARGUMENTS and the repo, and say what you inferred.
A skipped question takes the default in parentheses, listed as an assumption in Step 2b. Prototype
lane (the user says prototype or demo): ask only questions 1, 2, and 10, plus where the data is (a
CSV or JSON export counts as an answer); default the rest, with the console as the shell.

1. Role: shopping agent, merchant agent, or both. Both means two sibling modules, each with its
   own backend, config, skills directory, and sessions; one process may mount both, as
   `examples/retail/api/main.py` does.
2. Language: Python imports the packages; any other language ports them. (Default: the repo's.)
3. Where the agent runs (its own service, a router in an existing app, serverless, a scheduled
   job) and on which path (the Messages API runtime, the Agent SDK, Managed Agents). On the
   Messages API path, how the app keeps a session today: the store, its key, how a request carries
   it, what expires it. (Default: its own service on the Messages API runtime, over the reference's
   in-memory store, with a TODO naming the app's.)
4. How requests reach the model: the Anthropic API, a cloud platform (`docs/deployment.md` gives
   the client class and model ids), or a gateway, which must serve `/v1/messages` with streaming.
   (Default: the Anthropic API.)
5. Systems, one per backend method. Shopping: catalog and search, cart, orders, profile, policy
   content, fulfillment. Merchant: metrics, listings, inventory and order issues, pricing,
   campaigns. Each is live, sandbox, not wired yet, or absent (the business has no such system:
   a referral surface has no cart, a venue has no restocks). (Default: not wired yet; a data
   export makes the backend fixture-backed.)
6. Identity: how a caller is authenticated and where the user or merchant id lives, per surface.
   Credentials: how the backend authenticates to each system in question 5 (a service credential,
   or a user token your gateway exchanges), which the host resolves from the session and the
   backend attaches server-side. Time zone: the user's, if requests name times. A flow with a fixed
   step order (verify, then credit check, then submit) keeps its state in the backend and refuses
   an out-of-order call. Record whether a principal can be a guest; a guest who signs in starts a
   new session. (Default: a fixed development principal bound at session start, with a TODO
   naming the future source; memory-personalization stays unindexed until a real principal
   exists; the server's clock.)
7. Posture: a single store; a marketplace, where third parties author the listings; or a referral
   surface, which lists other sellers' offers and hands the customer off to buy, owning no cart,
   payment, or order lifecycle (question 5 marks those absent, which removes `checkout` with the
   cart; the handoff is the deployment's own presentation extension). (Default: single store.)
8. Merchant agent: the approval surface (a portal button, a console prompt, a review queue, or
   none yet), which becomes `MerchantAgentConfig.approval_surface`; and who enforces approval.
   With `require_host_approval=True`, `apply_change` succeeds only for a change the surface
   marked approved, whatever is typed in chat. With `False`, a per-change approval in chat is the
   approval and only the model enforces it; choose `False` only after running the evals on the
   model you ship. Describe both settings and let the user choose. (Default: none yet, pending;
   `require_host_approval=True`.)
9. Surfaces: a UI, a text-only channel, a console, or headless. Each gets a renderer mode in the
   record: `components` when it renders `ui` events, `text` when the shell formats each payload as
   text. For a UI: what renders it, and which of the role's components already have a card.
   Shopping agent: what completes the purchase after the `checkout` card: the app's own checkout
   route, the platform's hosted checkout URL (`docs/backends.md` says when), or one handoff per
   seller on a marketplace; and where that URL comes from (`StorefrontBackend.checkout_handoff`,
   or the host at render time).
   (Default: one UI, `components`, no existing cards, the checkout handoff recorded as a TODO.)
10. Domain: what they sell or operate, and the nearest directory under `examples/`. The answer
    sets `domain_search_notes` and `domain_rules` in Step 3. Then the catalog's shape, per
    `docs/backends.md`: (a) whether anything is sold with options (size, color, tier), how the
    platform models them (parent and child records, rows linked by a group key, or a product shell
    with variants), and the largest family's variant count; (b) whether a price depends on the
    request (dates, a store, an account), and whether one item comes from several sellers;
    (c) merchant agent: which of traffic, conversion, average order value, unit cost, campaign
    spend or revenue, stock alerts, and order issues the platform cannot supply, and how far back
    its order history goes. (Default: no options, one price per item, every figure available.)
11. v1 flows: the role's five, one line each with the tools it calls (the tables in
    `/add-commerce-flow`). A flow whose tools depend on a system that is absent or not wired yet
    stays unindexed (purchase-research opens with `search_policies`; customer-care needs orders
    and policy content). (Default: all five copied and indexed; a smaller v1 copies all five and
    indexes the subset.)
12. Memory in v1 sets `enable_memory`; `memory_retention_days` and `memory_blocked_patterns`
    (`BaseAgentConfig`, `commerce-common/commerce_common/config.py`) keep their defaults unless the
    user names values. (Default: on.)
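
Question 6's fixed step order is easiest to see in code. This is a minimal sketch, assuming the
backend keys progress by session id; `StepOrder`, `OutOfOrderStep`, and the step names are
hypothetical and do not come from the reference packages.

```python
from typing import Callable, Dict, Tuple, TypeVar

T = TypeVar("T")


class OutOfOrderStep(Exception):
    """Hypothetical error for a step called before its turn or after the flow ended."""


class StepOrder:
    """Hypothetical backend-side state for a flow with a fixed step order."""

    def __init__(self, steps: Tuple[str, ...] = ("verify", "credit_check", "submit")) -> None:
        self._steps = steps
        # Session id -> completed step count. In memory here; a real backend persists it.
        self._done: Dict[str, int] = {}

    def run(self, session_id: str, step: str, action: Callable[[], T]) -> T:
        done = self._done.get(session_id, 0)
        if done == len(self._steps):
            raise OutOfOrderStep("the flow is already complete")
        if step != self._steps[done]:
            raise OutOfOrderStep(f"expected {self._steps[done]}, got {step}")
        result = action()  # If this raises, progress does not advance.
        self._done[session_id] = done + 1
        return result
```

Progress advances only after the action returns, so a failed credit check can be retried but not
skipped, whatever order the model calls the tools in.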

Do not ask about scale, cost, or model tier; the config defaults hold until evals say otherwise.
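
When explaining question 8, the difference between the two settings is who holds the check. The
sketch below illustrates it with a hypothetical `ToyLedger`, which is not the reference's
`ChangeLedger`; only the `require_host_approval` name comes from the config.

```python
from typing import Callable, Dict


class NotApproved(Exception):
    """Hypothetical error for an apply attempted without the host's mark."""


class ToyLedger:
    """Hypothetical stand-in that tracks staged changes and the host's approval mark."""

    def __init__(self, require_host_approval: bool = True) -> None:
        self._require = require_host_approval
        self._approved: Dict[str, bool] = {}

    def stage(self, change_id: str) -> None:
        self._approved[change_id] = False

    def mark_approved(self, change_id: str) -> None:
        # Called by host code (the approval surface); never exposed as a tool.
        if change_id not in self._approved:
            raise KeyError(change_id)
        self._approved[change_id] = True

    def apply(self, change_id: str, write: Callable[[str], None]) -> None:
        approved = self._approved[change_id]  # KeyError for a change that was never staged.
        # With require_host_approval=False no code checks approval; only the model does.
        if self._require and not approved:
            raise NotApproved(change_id)
        write(change_id)
        del self._approved[change_id]  # An applied change cannot be applied again.
```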

## Step 2b: Plan back and record

Play the plan back in one message and get a yes before writing code:

- Role(s); with both, each line below appears once per agent.
- Layout: packages imported or ported, the module name and location, how it joins lint and tests.
- Shell and client: the shape from Step 3, the client class, the model ids.
- Identity binding per surface.
- Backend methods: live, sandbox, fixture, stub (to be wired), or absent; which config switch turns
  off each absent system, and which tools each stub leaves answering "unavailable" (Step 3's table).
- Sessions: the store the record joins and where it is written back (request end and stream end).
- Posture (single store, marketplace, referral); per surface, the renderer mode and, for a UI,
  the component table from Step 3 (each component: its existing card, or a new one); the
  checkout handoff.
- v1 index: flows indexed; flows copied and unindexed, with the reason.
- Gates: fencing, provenance, caps, the prompt-stability test; merchant agent:
  guardrails, host approval, and the approval surface.
- Assumptions taken for skipped questions; the reference tag or commit, and where the clone lives,
  since the hosted path reads `managed-agents/` and `scripts/deploy_managed_agent.sh` from it.

Name the skill behind each line where one applies. On yes, write the plan into the project's
`CLAUDE.md` under `## Commerce agent decision record` (a subsection per agent when both), with
`domain_search_notes` and `domain_rules`; record the auth mechanism and the principal's
source, never a credential. `/add-commerce-flow` and `/author-commerce-evals` read this section;
update it when a decision changes.
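
An update replaces the section rather than appending a second copy. A minimal sketch, assuming the
section ends at the next `#` or `##` heading and that no fenced block inside it starts a line that
way; `upsert_record` is a hypothetical helper.

```python
HEADING = "## Commerce agent decision record"


def upsert_record(text: str, body: str) -> str:
    """Hypothetical helper: return CLAUDE.md's text with the record added or replaced."""
    section = f"{HEADING}\n\n{body.strip()}\n"
    lines = text.splitlines(keepends=True)
    start = next((i for i, line in enumerate(lines) if line.rstrip() == HEADING), None)
    if start is None:
        prefix = text.rstrip("\n")
        return f"{prefix}\n\n{section}" if prefix else section
    # Per-agent "###" subsections belong to the record, so only "# " and "## " end it.
    end = next(
        (i for i in range(start + 1, len(lines)) if lines[i].startswith(("# ", "## "))),
        len(lines),
    )
    rest = "".join(lines[end:])
    return "".join(lines[:start]) + section + (f"\n{rest}" if rest else "")
```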

## Step 3: Scaffold

**Python.** In the project's virtualenv, `pip install -r requirements.txt` from the reference's
root installs its seven packages and their pinned dependencies. The project's own
`requirements.txt` pins them at the recorded ref
(`git+https://github.com/anthropics/commerce-agents@<ref>#subdirectory=<PACKAGE_DIR>` for
`commerce-common` and the role's `core` and runtime directories) or vendors them; it never uses an
editable path. A directory named as an importable module holds the project's backend (a
`StorefrontBackend` or `MerchantBackend` subclass), its config (`ShoppingAgentConfig` or
`MerchantAgentConfig`), a copy of the role's `skills/`, its own `evals/` and `tests/`, and a shell;
prompt, tools, gates, and executor are imported.
Construct `ShoppingAgent` or `MerchantAgent` with `backend=`, `skills_dir=` or `skills=`,
`config=`, `client=`, and a `memory_store=` from `commerce-common/commerce_common/memory.py`.
Flows outside the v1 index are parked under `skills/_staged/`: `load_skills` in
`commerce-common/commerce_common/skills.py` reads direct children only, and `/add-commerce-flow`
moves a flow back up.
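
The sketch below shows why parking works: a scan of direct children never reaches a flow one level
deeper. It assumes each flow is a directory holding a `SKILL.md`; the three helpers are
hypothetical and are not `load_skills` itself.

```python
from pathlib import Path
from typing import List


def indexed_flows(skills_dir: Path) -> List[str]:
    # Assumed layout: skills/<flow>/SKILL.md. One "*" matches direct children only,
    # so skills/_staged/<flow>/SKILL.md is not found.
    return sorted(path.parent.name for path in skills_dir.glob("*/SKILL.md"))


def park(skills_dir: Path, flow: str) -> None:
    """Move a flow out of the index, keeping its files unchanged."""
    staged = skills_dir / "_staged"
    staged.mkdir(exist_ok=True)
    (skills_dir / flow).rename(staged / flow)


def unpark(skills_dir: Path, flow: str) -> None:
    """Move a parked flow back up, into the index."""
    (skills_dir / "_staged" / flow).rename(skills_dir / flow)
```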

**Shells.** A service copies `examples/demo_common/sessions.py` and `build_app`,
`append_user_turn`, and `stream_turn` from `host.py`. Question 3's store goes behind a
`SessionStore` subclass overriding the six storage methods (`read_state`, `write_state`,
`read_messages`, `write_messages`, `delete`, `session_ids_for_user`); `write_state` is a
compare-and-set on the version, and the store handles expiry. The request dependency writes the
record back when the request ends, and `stream_turn` does so when the stream ends, so routes do not
call `save`; code holding a record outside a request (a fan-out, seeding) calls it itself.

`storefront.py` and `merchant.py` stay in the reference; most of each serves the demo web apps. The
service writes its own routes: session start, passing question 6's principal to
`SessionStore.start` (the line that authentication replaces); chat, streaming the turn's
`AgentEvent`s through `to_sse`; memory, via `install_memory_routes` in `demo_common/memory.py`;
and, for the merchant agent, apply and discard, as `change_action` does.

A buffered shell returns one turn's events, minus `ui_partial`, in one response, and a channel
posts that response; the console prints each `ui` event as a labeled block; a scheduled shell
follows `run_morning_digest.py`. The Agent SDK path uses the role's `make_options`; the Managed
Agents path uses the role's `managed-agents/` directory and `scripts/deploy_managed_agent.sh`.

The reference `SessionStore`, the mock backends' carts, and `ChangeLedger` live in one process's
memory: run one worker until question 3's store, the real cart service, and a change store replace
them, since a second worker silently splits sessions and carts between processes. Pass the user's
IANA `timezone` (or an aware `now`) on the session context; the example host's `datetime.now()` is
the server's clock.
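
The compare-and-set behind `write_state` can be sketched on SQLite, chosen here only because it
ships with Python. The class, the table, the methods, and `VersionConflict` are this sketch's
own; take the real signatures from `sessions.py`.

```python
import json
import sqlite3
from typing import Optional, Tuple


class VersionConflict(Exception):
    """Hypothetical error: another writer saved the session first."""


class SqliteStateTable:
    """Hypothetical state storage with its own methods, not SessionStore's."""

    def __init__(self, path: str = ":memory:") -> None:
        self._db = sqlite3.connect(path)
        self._db.execute(
            "CREATE TABLE IF NOT EXISTS state ("
            "session_id TEXT PRIMARY KEY, version INTEGER NOT NULL, body TEXT NOT NULL)"
        )

    def load(self, session_id: str) -> Optional[Tuple[dict, int]]:
        row = self._db.execute(
            "SELECT body, version FROM state WHERE session_id = ?", (session_id,)
        ).fetchone()
        return None if row is None else (json.loads(row[0]), row[1])

    def compare_and_set(self, session_id: str, state: dict, expected_version: int) -> int:
        body = json.dumps(state)
        with self._db:  # Commits on success, rolls back on error.
            if expected_version == 0:  # This sketch's convention: 0 means "not stored yet".
                cursor = self._db.execute(
                    "INSERT OR IGNORE INTO state VALUES (?, 1, ?)", (session_id, body)
                )
            else:
                # The compare and the set are one statement, so no write can slip between them.
                cursor = self._db.execute(
                    "UPDATE state SET version = version + 1, body = ? "
                    "WHERE session_id = ? AND version = ?",
                    (body, session_id, expected_version),
                )
        if cursor.rowcount != 1:
            raise VersionConflict(session_id)
        return expected_version + 1
```

Two requests that read the same version cannot both write: the second matches no row and gets the
conflict instead of overwriting the first.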

**UI.** The app renders the event stream: `examples/web-shared/protocol.ts` mirrors the event list
in `commerce_common/streaming.py`, and `turn.ts` shows a `ui_partial` replaced by its `ui`. Write
the surface's component table into the record, one row per component in the role's
`PRESENTATION_COMPONENTS` (`enrichment.py`; the payload model in `tools/presentation.py` is the
card's props), naming the existing card from question 9 or a new one; `present_suggestions` renders
as chips on the composer. Shopping agent: the `checkout` card hands off to question 9's answer (a
route, a hosted checkout URL, or a per-seller handoff), and is a stub with a TODO until that
handoff exists. A project without a frontend starts from the `examples/retail/` web apps over
`examples/web-shared/` (`npm ci` in `examples/`).
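
The replacement of a `ui_partial` by its `ui` amounts to a fold keyed by card. The final `ui`
event carries the same `stream_id` as its partials; `fold_cards` is hypothetical, and
`protocol.ts` has the real shapes.

```python
from typing import Dict, Iterable, List


def fold_cards(events: Iterable[dict]) -> List[dict]:
    """Hypothetical reducer: one card per stream_id, in the order the cards first appeared."""
    cards: Dict[str, dict] = {}
    for event in events:
        if event["type"] not in ("ui_partial", "ui"):
            continue  # Text and other events render elsewhere.
        final = event["type"] == "ui"
        current = cards.get(event["stream_id"])
        if current is not None and current["final"] and not final:
            continue  # A late partial never overwrites a finished card.
        # Reassigning an existing dict key keeps its position, so the card does not move.
        cards[event["stream_id"]] = {"event": event, "final": final}
    return list(cards.values())
```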

**Fixture-backed backend.** With an export and no systems, model the backend on `MockRetail` and
`MockRetailMerchant`, loading the export where they load
`examples/demo_common/storefront_fixtures.py` or `merchant_fixtures.py`; index the flows the data
supports and record "fixture-backed".
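
The loading half might look like this for a CSV export. The `id`, `title`, and `price` columns and
the `FixtureCatalog` class are hypothetical; the real backend wraps something like it and returns
the role's own types.

```python
import csv
from decimal import Decimal
from typing import Dict, List, Optional, TextIO


class FixtureCatalog:
    """Hypothetical in-memory catalog, read once from an export."""

    def __init__(self, export: TextIO) -> None:
        self._items: Dict[str, dict] = {}
        for row in csv.DictReader(export):  # Assumed columns: id, title, price.
            price = (row["price"] or "").strip()
            self._items[row["id"]] = {
                "id": row["id"],  # Opaque: kept exactly as exported.
                "title": row["title"],
                "price": Decimal(price) if price else None,  # A blank is None, not zero.
            }

    def get(self, product_id: str) -> Optional[dict]:
        return self._items.get(product_id)

    def search(self, query: str) -> List[dict]:
        # Matches items whose title contains every query word, ignoring case.
        words = query.lower().split()
        return [
            item
            for item in self._items.values()
            if all(word in item["title"].lower() for word in words)
        ]
```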

**Other languages.** Port module by module and keep the names; a file listed without the
`commerce_common/` prefix comes from the role's package:

```
<agent>/
  config, prompt        config.py, prompt.py, commerce_common/prompt_assembly.py
  backend               backend.py
  tools                 tools/registry.py, in the same order
  fencing               commerce_common/fencing.py, fencing.py
  gates                 gates.py
  presentation          commerce_common/presentation.py, enrichment.py
  executor, streaming   commerce_common/execution.py, commerce_common/streaming.py, executor.py
  changes               changes.py (merchant agent)
skills/  evals/  tests/
```

Port `test_prompt.py` and `test_gates.py` from the role's `core/tests/` (fixtures in the repo-root
`conftest.py`), `commerce-common/tests/test_fencing.py`, and `FakeClient` from
`commerce-common/commerce_common/testing.py`; decide whether the port emits `ui_partial`
(`parse_partial_json` in `streaming.py`).
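
To size that decision, here is one way to parse a JSON prefix: close whatever is open, and back up
a character at a time until the result parses. This is a swapped-in technique with hypothetical
names, not `parse_partial_json`; a port follows the reference's behavior.

```python
import json
from typing import Any, List


def _close(prefix: str) -> str:
    """Append the quote and brackets the prefix leaves open."""
    closers: List[str] = []
    in_string = escaped = False
    for ch in prefix:
        if in_string:
            if escaped:
                escaped = False
            elif ch == "\\":
                escaped = True
            elif ch == '"':
                in_string = False
        elif ch == '"':
            in_string = True
        elif ch in "{[":
            closers.append("}" if ch == "{" else "]")
        elif ch in "}]" and closers:
            closers.pop()
    return prefix + ('"' if in_string else "") + "".join(reversed(closers))


def parse_prefix(text: str) -> Any:
    """Hypothetical helper: parse the longest prefix that is valid once closed, else None."""
    for end in range(len(text), 0, -1):
        try:
            return json.loads(_close(text[:end]))
        except json.JSONDecodeError:
            continue  # A dangling key, comma, or escape: drop one character and retry.
    return None
```

In this sketch's result, a trailing string or number may still be incomplete (`12` on the way to
`129`).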

**Rules for the generated code.**

- Write the backend first, one method per system from question 5, typed against the real API
  shapes and wired by this table:

  | System | Flow indexed | Method and config |
  |---|---|---|
  | absent | no | the config switch goes off (`enable_cart`, `enable_orders`, `enable_policies`, `enable_fulfillment` on `ShoppingAgentConfig`; `enable_listing_edits`, `enable_inventory`, `enable_pricing`, `enable_campaigns` on `MerchantAgentConfig`), which removes that system's tools and prompt lines on every path; the method raises `NotImplementedError` so nothing calls it by accident |
  | not yet wired | no | the switch stays on; shopping: raises, and the executor answers that the tool is temporarily unavailable; merchant: raises `ChangeNotApplicable` naming the system |
  | live or sandbox | yes | calls the system |
  | live | no | reads call the system; merchant `stage_*` methods raise `ChangeNotApplicable` |

  Each stub carries a TODO. A raise reaches the model as the executor's `unavailable_text` unless
  `domain_error` (`BaseToolExecutor`, `commerce-common/commerce_common/execution.py`) maps it:
  `ShoppingToolExecutor` maps `NotOffered` (`shopping_agent/backend.py`, for one item or seller
  the store does not serve while the system itself is on) and `MerchantToolExecutor` maps
  `ChangeNotApplicable` (`merchant_agent/changes.py`); a port or an executor subclass maps its
  own there and is passed as `executor_class=` to the agent, the SDK toolset, or `build_server`.
  A read that needs a signed-in customer on an anonymous session (order history for a guest) is
  such a case: the backend raises its own exception and `domain_error` tells the model to ask the
  customer to sign in.
- Ids are opaque strings passed through unchanged, so a platform's global ids (which may contain
  `/` or `:`) serve as product, listing, variant, and change ids. A write the platform
  deduplicates takes an idempotency key derived from the session id and a hash of the cart lines.
- From answer 10a: the backend's `get_product_details` (and `get_listing`) returns a family with
  `options` and its `variants`, each with `option_values` and `variant_of`, mapped from the
  platform's model by the table in `docs/backends.md`. Its docstring states which platform
  object became which shape and which id a one-variant product carries. `add_to_cart` raises
  `Unavailable` for an out-of-stock variant, naming in-stock siblings, and a family past the
  size limit is split by its leading option.
- From 10b: a request-dependent price states its context in `attributes` and the dimension goes in
  `domain_search_notes`; several sellers per item means the backend returns the offer it would
  sell.
- From 10c: each figure the platform lacks is returned as `None` with a `note` (never zero); alerts
  and issues the platform has no object for are derived from stock and orders, or returned empty
  with a `note`; store-wide gaps go in a `limitations` list of `DataLimitation` in
  `get_merchant_context`.
- Each choice made from 10a, 10b, and 10c lands in the decision record.
- Domain search dimensions go in `SearchFilters.attributes`, described in `domain_search_notes`,
  and a price that depends on a date or an account says so in `Product.attributes`;
  the schema stays as it is.
- Shopping agent: the domain's own conduct rules go in `domain_rules`, one prompt bullet each
  (the travel, telecom, and entertainment examples set them). Merchant agent: extend the guardrail
  tuples `protected_fields`, `price_bearing_fields`, and `listing_update_blocked_fields`; assigning
  a tuple replaces the defaults.
- Merchant agent: the config carries question 8's `require_host_approval` and
  `approval_surface`, and the record states who enforces approval. With host approval, host code
  sets the mark, as `change_action` does (commerce-merchant-operations skill); `apply_change` in
  the backend performs the platform write either way.
- No payment or order-placement code: `checkout` renders the cart for the host's own flow.
- Fencing and provenance come with the imported executor and runtime and stay on
  (commerce-trust-safety skill, identity included).
- Skills are copied unchanged; prompt, tools, and index are built once per process
  (commerce-architecture skill for the layer table, commerce-prompt-caching for the cache rules).
- A surface that cannot render components keeps the presentation tools (commerce-ui-tools skill)
  and formats each payload, `present_suggestions` included, as text.
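
One of these rules, the idempotency key, is sketched below.

```python
import hashlib
import json
from typing import Iterable


def idempotency_key(session_id: str, lines: Iterable[dict]) -> str:
    # Sorting makes the key independent of line order.
    canonical = json.dumps(sorted(json.dumps(line, sort_keys=True) for line in lines))
    cart_hash = hashlib.sha256(canonical.encode()).hexdigest()
    # Hashing again keeps the raw session id out of the request to the platform.
    return hashlib.sha256(f"{session_id}\n{cart_hash}".encode()).hexdigest()
```

A retry of the same cart in the same session produces the same key, so the platform deduplicates
it; a changed quantity or another session produces a new one.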

## Step 4: Verify and hand off

1. Run the project's linter on the generated code, and its type checker when it has one.
2. Construct the agent with the stub backend and `FakeClient([text_message("hello")])` from
   `commerce_common.testing`, send one message, and assert a `text_delta` event comes back. On a
   service, send it through the chat route and load the session again: the transcript holds
   the turn, which proves question 3's store.
3. With credentials for question 4's platform, run one turn on the real client and show the reply.
4. Grep the shell: after session start, requests carry the session id alone; no request field or
   tool argument names a user, merchant, or operator (commerce-trust-safety rule 10).
5. Print what to do next:
   - commit the scaffold with the decision record;
   - confirm `requirements.txt` pins the packages at the recorded ref or vendors them;
   - wire each stub from question 5, the session store, and the checkout handoff left as TODOs;
   - `/add-commerce-flow` with `search-discovery` or `performance-insights`, then
     `/author-commerce-evals` once a flow works;
   - read the reference's `docs/deployment.md` and `docs/safety.md` before exposing the agent.


With both agents, repeat items 1 to 4 for each agent.
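
Item 4's check can also live in `tests/`. A minimal sketch, assuming request models and tool
arguments are available as JSON Schema dictionaries; `identity_fields` is hypothetical, does not
follow `$ref`, and supplements the grep rather than replacing it.

```python
import re
from typing import List

IDENTITY_WORDS = {"user", "merchant", "operator"}


def identity_fields(schema: dict, path: str = "") -> List[str]:
    """Hypothetical check: list the properties whose names contain an identity word."""
    found: List[str] = []
    for name, child in schema.get("properties", {}).items():
        where = f"{path}.{name}" if path else name
        # Split snake_case and camelCase alike: "userId" and "user_id" both yield "user".
        words = re.sub(r"(?<!^)(?=[A-Z])", "_", name).lower().split("_")
        if IDENTITY_WORDS.intersection(words):
            found.append(where)
        found.extend(identity_fields(child, where))
    items = schema.get("items")
    if isinstance(items, dict):
        found.extend(identity_fields(items, f"{path}[]"))
    return found
```

Assert an empty result for every request model after session start and for every tool's arguments.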
