---
name: commerce-architecture
description: How the reference commerce agents of either role are structured, covering the loop, where each rule lives, skills, the backend interface, delegates, and model fields. Load when designing or reviewing the structure of a shopping or merchant agent.
---

# Commerce agent architecture

Paths are in the reference repo: `commerce_common/` is `commerce-common/commerce_common/`, `shopping_agent/` is
`shopping-agent/core/shopping_agent/`, `merchant_agent/` is `merchant-agent/core/merchant_agent/`, and the runtimes are
`shopping-agent/runtime-messages-api/shopping_agent_runtime/` and `merchant-agent/runtime-messages-api/merchant_agent_runtime/`.

## One loop

- One model owns the conversation. A turn is `ShoppingAgent.stream_turn` or `MerchantAgent.stream_turn` (each
  runtime's `orchestrator.py`): the model reads the cached prompt, calls tools (one round's calls run
  concurrently), and ends with text plus presentation calls. There is no router, classifier, or hand-off.
- Every call on every path runs through the role executor (`ShoppingToolExecutor` in `shopping_agent/executor.py`,
  `MerchantToolExecutor` in `merchant_agent/executor.py`) over `BaseToolExecutor` in `commerce_common/execution.py`.
  The Messages API runtime, the Agent SDK toolset, and the MCP server call the same `execute`, which never raises;
  after `max_tool_iterations` rounds (`commerce_common/config.py`) the runtime forces a round without tools.
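
A minimal, non-streaming sketch of that loop, showing concurrent calls within a round, an `execute` that never
raises, and the forced final round. Only `execute` and `max_tool_iterations` come from the reference; `ToolCall`,
`ModelReply`, `Executor`, `run_turn`, the `tools_allowed` flag, and the result shapes are hypothetical stand-ins.

```python
import asyncio
from dataclasses import dataclass, field


@dataclass
class ToolCall:  # hypothetical shape
    name: str
    args: dict


@dataclass
class ModelReply:  # hypothetical shape
    text: str = ""
    calls: list = field(default_factory=list)


class Executor:  # hypothetical stand-in for the role executor
    def __init__(self, handlers: dict):
        self._handlers = handlers

    async def execute(self, call: ToolCall) -> dict:
        """Return a result or an error payload instead of raising."""
        handler = self._handlers.get(call.name)
        if handler is None:
            return {"error": f"unknown tool: {call.name}"}
        try:
            return {"result": await handler(**call.args)}
        except Exception as exc:  # a failure becomes data the model can read
            return {"error": str(exc)}


async def run_turn(model, executor, messages: list, max_tool_iterations: int) -> str:
    for _ in range(max_tool_iterations):
        reply = await model(messages, tools_allowed=True)
        if not reply.calls:
            return reply.text
        # One round's calls run concurrently; gather keeps results in call order.
        results = await asyncio.gather(*(executor.execute(c) for c in reply.calls))
        messages.append({"calls": reply.calls, "results": results})
    # Rounds exhausted: the same model must now answer without tools.
    return (await model(messages, tools_allowed=False)).text


async def search(query: str) -> list:
    return [f"{query}-1"]


async def broken() -> None:
    raise RuntimeError("backend down")


async def stubborn_model(messages, tools_allowed):
    """Fake model that calls tools for as long as it is allowed to."""
    if tools_allowed:
        return ModelReply(calls=[ToolCall("search", {"query": "boots"}), ToolCall("broken", {})])
    return ModelReply(text="Here is what I found.")


log = []
executor = Executor({"search": search, "broken": broken})
answer = asyncio.run(run_turn(stubborn_model, executor, log, max_tool_iterations=2))
```

Because `execute` returns errors as data, the failing call does not discard the result of the call beside it.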

## Where a rule lives

| A rule that applies | Lives in | Reference |
|---|---|---|
| While one call's arguments are being filled in | That tool's description | `build_tools` in each role's `tools/registry.py` |
| On most turns: cart and checkout, the staged-write contract, presentation grammar, tool order, trust rules | The static prompt | `build_static_system` in each role's `prompt.py` |
| On the minority of requests that need a multi-step procedure | A skill, loaded on demand | `shopping-agent/skills/`, `merchant-agent/skills/` |

A rule that the core journey needs in most conversations moves out of its skill and into the static prompt. This
table is the one statement of the layering.

## Skills

- A skill is a directory holding `SKILL.md`: frontmatter `name` and `description`, then the body (`parse_skill_md`
  in `commerce_common/skills.py`). The description names the request class; it carries no sample utterances.
- The static prompt carries the index alone (`SkillRegistry.index_block`, sorted by name) and `load_skill` returns
  one body (`_load_skill` in `commerce_common/execution.py`). On the Agent SDK, `ensure_project_skills` links the
  same directories into `.claude/skills/` and `SKILL_TOOL_ADAPTER` points the model at the SDK's `Skill` tool
  (`commerce_common/agent_sdk.py`); the hosted manifests list the directories under `skills[]` in `agent.yaml`.
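
The split between index and body can be sketched as follows. `Skill`, `parse_skill`, `Registry`, the index line
format, and the two sample skills are hypothetical, not the reference `parse_skill_md` or `SkillRegistry`; the parser
assumes flat, single-line `key: value` frontmatter rather than full YAML.

```python
from dataclasses import dataclass


@dataclass(frozen=True)
class Skill:  # hypothetical shape
    name: str
    description: str
    body: str


def parse_skill(text: str) -> Skill:
    """Split SKILL.md text into frontmatter fields and body."""
    if not text.startswith("---\n"):
        raise ValueError("SKILL.md must open with frontmatter")
    header, closer, body = text[4:].partition("\n---\n")
    if not closer:
        raise ValueError("frontmatter is not closed")
    fields = {}
    for line in header.splitlines():  # assumption: one `key: value` per line
        key, _, value = line.partition(":")
        fields[key.strip()] = value.strip()
    return Skill(fields["name"], fields["description"], body.strip())


class Registry:  # hypothetical stand-in
    def __init__(self, skills):
        self._by_name = {skill.name: skill for skill in skills}

    def index(self) -> str:
        """Names and descriptions only, sorted by name; this goes in the static prompt."""
        return "\n".join(
            f"- {name}: {self._by_name[name].description}" for name in sorted(self._by_name)
        )

    def load(self, name: str) -> str:
        """One body, returned only when the model asks for it."""
        skill = self._by_name.get(name)
        return skill.body if skill else f"unknown skill: {name}"


returns = parse_skill("---\nname: returns\ndescription: Handling a return.\n---\nFind the order first.")
gifting = parse_skill("---\nname: gifting\ndescription: Choosing a gift.\n---\nAsk about the recipient.")
registry = Registry([returns, gifting])
```

Sorting makes the index the same string whatever order the directories are discovered in, so discovery order cannot
change the cached prompt's bytes.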

## The backend interface

A deployment implements one abstract class per role; nothing else reaches its systems.

- `StorefrontBackend` (`shopping_agent/backend.py`): 11 abstract methods across catalog (2), cart (4), preferences (1),
  orders (2), policies (1), and fulfillment (1); `get_account_context`, `get_disclosure`, and `checkout_handoff` have
  defaults. No method places an order or moves money; `checkout_handoff` names where payment happens (a hosted
  checkout URL, or one per seller) and the host renders it.
- `MerchantBackend` (`merchant_agent/backend.py`): 16 abstract methods across reads (8: performance 3, catalog 2,
  inventory and order health 2, pricing 1) and the change lifecycle (8: five `stage_*`, `get_pending_changes`,
  `apply_change`, `discard_change`); `execute_analysis_query`, `get_analysis_schema`, and `get_merchant_context` have
  defaults.
- A product or listing sold by size, color, or tier is a family record carrying `options`, and each of its variants
  is a record with `option_values` and `variant_of`. Cart, price, and restock writes take a variant's id; the gates
  hold a call that passes a family's id. `docs/backends.md` has the mapping from common catalog models and what to
  return for a figure the platform cannot supply.
- Eligibility, pricing, inventory, and quantity rules are enforced in the backend; the gates check provenance and
  caps (commerce-trust-safety). Everything a backend returns is fenced before the model reads it.
- A system that is not wired yet is a method that fails (merchant methods raise `ChangeNotApplicable` from
  `merchant_agent/changes.py`); the tool stays registered, so prompt bytes do not change. A system the business
  does not have at all is absent: its `enable_*` switch on the role's config is off, which removes its tools
  (`absent_tools()`) and prompt lines on all three paths, and the executor refuses those tool names. The skills
  that need it are parked under `skills/_staged/`, and the prompt bytes are then fixed for that deployment.
  `NotOffered` (`shopping_agent/backend.py`) is the narrower signal: one item or seller the store does not serve
  while the system itself is on.
- `executor_class=` on `ShoppingAgent` / `MerchantAgent`, the SDK toolsets, and the MCP servers' `build_server`
  takes a subclass of the role's executor for a deployment's own `domain_error` mapping or result wording.
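
A rough sketch of three outcomes from the list above: a system that is not wired yet, a system that is absent, and a
write aimed at a family id. `ChangeNotApplicable`, `absent_tools()`, `options`, `option_values`, `variant_of`, and the
three `stage_*` names come from the reference; the method arguments, the config switch, the catalog rows, and the
result shapes are this sketch's own stand-ins.

```python
from abc import ABC, abstractmethod
from dataclasses import dataclass


class ChangeNotApplicable(Exception):
    """Local stand-in for the class in merchant_agent/changes.py."""


class Backend(ABC):  # hypothetical three-method slice of a backend
    @abstractmethod
    def stage_price_update(self, item_id: str, price_cents: int) -> dict: ...

    @abstractmethod
    def stage_inventory_action(self, item_id: str, quantity: int) -> dict: ...

    @abstractmethod
    def stage_promotion(self, item_id: str, percent: int) -> dict: ...


class DeploymentBackend(Backend):
    def stage_price_update(self, item_id, price_cents):
        return {"staged": item_id, "price_cents": price_cents}

    def stage_inventory_action(self, item_id, quantity):
        raise ChangeNotApplicable("inventory is not wired yet")

    def stage_promotion(self, item_id, percent):
        raise ChangeNotApplicable("no promotions system")


@dataclass(frozen=True)
class Config:
    has_promotions: bool = True  # local stand-in for an enable_* switch

    def absent_tools(self) -> frozenset:  # local stand-in
        return frozenset() if self.has_promotions else frozenset({"stage_promotion"})


ALL_TOOLS = ("stage_inventory_action", "stage_price_update", "stage_promotion")
CATALOG = {  # illustrative rows
    "tee": {"options": {"size": ["S", "M"]}},
    "tee-s": {"variant_of": "tee", "option_values": {"size": "S"}},
}


class Executor:  # hypothetical stand-in for the role executor
    def __init__(self, backend: Backend, config: Config):
        self._backend = backend
        # Decided once per deployment, never per request.
        self.tools = [t for t in ALL_TOOLS if t not in config.absent_tools()]

    def execute(self, name: str, **args) -> dict:
        if name not in self.tools:
            return {"refused": name}
        if "options" in CATALOG.get(args.get("item_id"), {}):
            return {"held": "pass a variant id, not a family id"}
        try:
            return {"result": getattr(self._backend, name)(**args)}
        except ChangeNotApplicable as exc:
            return {"not_applicable": str(exc)}
        except Exception as exc:  # any other backend failure is returned as data
            return {"error": str(exc)}


executor = Executor(DeploymentBackend(), Config(has_promotions=False))
unwired = executor.execute("stage_inventory_action", item_id="tee-s", quantity=10)
absent = executor.execute("stage_promotion", item_id="tee-s", percent=15)
held = executor.execute("stage_price_update", item_id="tee", price_cents=1900)
```

Wiring inventory later changes only the body of `stage_inventory_action`; the tool list, and so the prompt, stays the same.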

## Delegates

A second model call inside a turn takes one shape: a `DelegateExtension` (`commerce_common/delegation.py`). It
receives a brief and the handles in `DelegationContext`, never the conversation or the executor. It returns one
result validated against `result_model`, and it cannot write, present, or call a delegate. `_run_delegate` in
`commerce_common/execution.py` caps its calls per turn at `max_delegate_calls_per_turn`. `MerchantAgent` takes
`extra_delegates`, and its built-in delegate is `run_analysis` (commerce-merchant-operations). `ShoppingAgent`
registers none.
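
A minimal sketch of that contract: narrow inputs, a validated result, and a per-turn cap. `result_model` and
`max_delegate_calls_per_turn` come from the reference; `Context`, `Finding`, `Delegate`, and `TurnDelegates` are
hypothetical, and a dataclass type check stands in for the real validation.

```python
import asyncio
from dataclasses import dataclass
from typing import Callable


@dataclass(frozen=True)
class Context:  # hypothetical: read handles only, no conversation, no executor
    query: Callable[[str], list]


@dataclass(frozen=True)
class Finding:  # hypothetical result model
    summary: str
    rows_read: int

    def __post_init__(self):
        if not isinstance(self.summary, str) or not isinstance(self.rows_read, int):
            raise TypeError("result does not match Finding")


@dataclass(frozen=True)
class Delegate:  # hypothetical stand-in for DelegateExtension
    name: str
    result_model: type
    run: Callable  # async (brief, context) -> dict


class TurnDelegates:
    """Built fresh each turn, so the count resets with the turn."""

    def __init__(self, context: Context, max_delegate_calls_per_turn: int):
        self._context = context
        self._cap = max_delegate_calls_per_turn
        self._used = 0

    async def call(self, delegate: Delegate, brief: str) -> dict:
        # Check and count before the first await, so concurrent calls cannot overshoot.
        if self._used >= self._cap:
            return {"error": f"{delegate.name}: call cap reached for this turn"}
        self._used += 1
        try:
            raw = await delegate.run(brief, self._context)
            return {"result": delegate.result_model(**raw)}
        except Exception as exc:  # covers both a failed run and a failed validation
            return {"error": f"{delegate.name}: {exc}"}


async def fake_analysis(brief: str, context: Context) -> dict:
    """Stands in for the second model call."""
    return {"summary": brief.upper(), "rows_read": len(context.query(brief))}


async def demo() -> list:
    turn = TurnDelegates(Context(query=lambda q: [1, 2, 3]), max_delegate_calls_per_turn=2)
    analysis = Delegate("analysis", Finding, fake_analysis)
    return await asyncio.gather(*(turn.call(analysis, b) for b in ("a", "b", "c")))


results = asyncio.run(demo())
```

In this sketch the limits follow from what is passed in: `Context` holds no executor, so the delegate has no handle
through which to write, present, or delegate again.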

## Model fields

`model` runs the turn loop and `memory_model` the post-turn extraction (`BaseAgentConfig` in `commerce_common/config.py`);
`analysis_model` runs the delegate, and `None` means `model` (`MerchantAgentConfig` in `merchant_agent/config.py`). The
SDK runtimes copy `config.model` and `thinking_effort` into the options; the manifests set `model.id` and `model.effort`.
Choose the values with your own evals.
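
A small sketch of how the three fields might resolve. The field names and the `None` fallback come from the
reference; `ModelFields`, `model_for`, the job labels, and the model ids are hypothetical placeholders.

```python
from dataclasses import dataclass
from typing import Optional


@dataclass(frozen=True)
class ModelFields:  # hypothetical: the real fields span two config classes
    model: str
    memory_model: str
    analysis_model: Optional[str] = None

    def model_for(self, job: str) -> str:  # hypothetical helper and job labels
        if job == "turn":
            return self.model
        if job == "memory":
            return self.memory_model
        if job == "analysis":
            # None means "use the turn-loop model".
            return self.model if self.analysis_model is None else self.analysis_model
        raise ValueError(f"unknown job: {job}")


shared = ModelFields(model="turn-model-id", memory_model="memory-model-id")
split = ModelFields("turn-model-id", "memory-model-id", analysis_model="analysis-model-id")
```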

## Do not

- Vary `tools[]` or the static prompt by request (commerce-prompt-caching).
- Put a most-turns rule in a skill, or a one-tool rule in the prompt.
- Enforce a cap or a permission in prompt text alone; it belongs in the executor or the backend.
- Let the model author a price, a figure, or a term; components are joined from server records (commerce-ui-tools).
- Add a domain tool to a core package; a vertical adds UI through `PresentationExtension` and keeps the rest in its own code.
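
The cap rule and the price rule above might look like this in code: the cap is checked where the write happens, and
a component takes only an id from the model. Every name, record, and limit here is a hypothetical illustration.

```python
RECORDS = {"sku-1": {"title": "Trail boot", "price_cents": 12900}}  # illustrative server records
MAX_LINE_QUANTITY = 5  # hypothetical cap


def product_card(model_args: dict) -> dict:
    """Join a component from the server record; only the id comes from the model."""
    record = RECORDS.get(model_args.get("id"))
    if record is None:
        return {"error": "unknown product"}
    return {"id": model_args["id"], "title": record["title"], "price_cents": record["price_cents"]}


def add_to_cart(cart: dict, item_id: str, quantity: int) -> dict:
    """Enforce the cap on the line total, so repeated small adds cannot pass it."""
    if item_id not in RECORDS:
        return {"error": "unknown product"}
    total = cart.get(item_id, 0) + quantity
    if quantity < 1 or total > MAX_LINE_QUANTITY:
        return {"error": "quantity outside the allowed range"}
    cart[item_id] = total
    return {"quantity": total}


card = product_card({"id": "sku-1", "price_cents": 1})  # the model's price is ignored
cart = {}
first = add_to_cart(cart, "sku-1", 4)
second = add_to_cart(cart, "sku-1", 2)
```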
