---
name: commerce-prompt-caching
description: The reference agents' cache-stable request assembly, covering the static system and per-request context split, the fixed tool list, the rolling conversation breakpoint, which config fields are prompt bytes, and verification. Load when writing or reviewing a commerce agent's prompt assembly, when cache reads are zero, or when a turn's latency or cost is the question.
---

# Cache-stable request assembly

Paths are abbreviated: `commerce_common/` is `commerce-common/commerce_common/`, `shopping_agent/` is
`shopping-agent/core/shopping_agent/`, and `merchant_agent/` is `merchant-agent/core/merchant_agent/`.

## The three breakpoints

A request's cacheable prefix runs `tools`, then `system`, then `messages`; a breakpoint marks the end of a span that the
next call reads back from cache, provided everything before the mark is unchanged. The reference agents place three,
all from `commerce_common/prompt_assembly.py`:

1. **The last tool**: `with_tool_cache_control(tools)`.
2. **The static system text**: `build_system_blocks(static)` marks it; nothing per request goes in `system`.
3. **The newest persisted message**: `build_request_messages(messages, rolling_breakpoint=...)` marks the last persisted
   block on the outgoing request only; the next call then reads the earlier rounds, search payloads included, from cache.
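
A minimal sketch of the three marks, assuming every message's `content` is a list of blocks and the last block accepts
`cache_control`. `mark_last` and `assemble_request` are hypothetical names, not the helpers in `prompt_assembly.py`:

```python
import copy


def mark_last(blocks):
    """Hypothetical helper: return a copy of blocks with a cache breakpoint on the final entry."""
    marked = copy.deepcopy(blocks)
    if marked:
        marked[-1]["cache_control"] = {"type": "ephemeral"}
    return marked


def assemble_request(tools, static_text, history):
    """Hypothetical helper: build the outgoing request without changing tools or history."""
    messages = copy.deepcopy(history)
    if messages:
        # Breakpoint 3 lands on the copy, so the stored history stays unmarked.
        # Assumes content is a list of blocks, not a bare string.
        messages[-1]["content"] = mark_last(messages[-1]["content"])
    return {
        "tools": mark_last(tools),  # breakpoint 1: the last tool
        "system": mark_last([{"type": "text", "text": static_text}]),  # breakpoint 2: the static text
        "messages": messages,
    }
```

Marking a copy is what lets the third breakpoint roll forward: each call marks its own newest block and leaves nothing
behind in the stored conversation.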

Everything per request goes in the context message: the role's `build_dynamic_context(...)` renders it once per turn,
`context_message(...)` wraps it as a system-role message, and the turn loop appends it to `messages` after the user's
message, where it stays. In the static block or the tool list, those bytes would break the system or tool span on every
request and invalidate the thinking blocks the model signed over the conversation. As a message they leave the
conversation append-only, and every turn reads the whole prior conversation, earlier context messages included, from
cache. The clock renders to the hour (`context_clock`).
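
The append-only shape can be sketched as follows. `hour_clock`, `begin_turn`, the `<data>` fence, the timestamp format,
and the `cart_items` field are all assumptions for illustration; the roles' own fence and fields differ:

```python
from datetime import datetime


def hour_clock(now: datetime) -> str:
    """Hypothetical: render the time truncated to the hour (the format is assumed)."""
    return now.strftime("%Y-%m-%d %H:00")


def begin_turn(messages: list, user_text: str, cart_items: int, now: datetime) -> None:
    """Hypothetical: append the user's message, then the turn's context as a system-role message."""
    context = f"<data>\ncart_items: {cart_items}\ntime: {hour_clock(now)}\n</data>"  # assumed fence and fields
    messages.append({"role": "user", "content": user_text})
    messages.append({"role": "system", "content": context})


messages = []
begin_turn(messages, "find boots", 0, datetime(2025, 1, 2, 9, 14))
messages.append({"role": "assistant", "content": "Here are some boots."})
first_turn = list(messages)

# The cart changed, but the new count arrives in a new message; the first turn's messages remain the prefix.
begin_turn(messages, "add the first pair", 1, datetime(2025, 1, 2, 9, 20))
prefix_intact = messages[: len(first_turn)] == first_turn
```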

On a model before 5.5 the same context text is a second system block after the static block's mark, so the conversation
is a cache read only until that text changes; `docs/deployment.md`, "Earlier models", lists the other differences.
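
A toy model of why the earlier-model layout loses only the conversation: treat each breakpoint's key as a hash of
everything before it. `span_keys` is hypothetical, and the hashing is a stand-in for the API's prefix match, not how the
API is known to compute it:

```python
import hashlib
import json


def span_keys(tools, static_text, context_text, messages):
    """Hypothetical: one cumulative key per breakpoint, in prefix order."""
    parts = {
        "tools": tools,
        "static": static_text,
        # The context block sits after the static mark, so it falls inside the messages span.
        "messages": [context_text, messages],
    }
    digest, keys = hashlib.sha256(), {}
    for name, part in parts.items():
        digest.update(json.dumps(part).encode())
        keys[name] = digest.hexdigest()  # covers this part and every earlier one
    return keys


history = [{"role": "user", "content": "find boots"}]
before = span_keys(["search"], "static", "cart_items: 0", history)
after = span_keys(["search"], "static", "cart_items: 1", history)
missed = [name for name in before if before[name] != after[name]]
```

Only the `messages` key differs between the two calls; a change to the tools would change all three.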

## The split as implemented

- `build_static_system(config, skills)` in each role's `prompt.py` renders identity, the most-turns rules, the fence
  notice, and the skill index from the config and the installed skills: the same bytes for the life of a deployment.
- `build_dynamic_context(...)` in the same module renders the per-request material inside the role's data fence: shopping
  takes preferences, memory facts, the cart, the page, the account block, and the time; merchant takes the store context,
  memory facts, and the time. Backend context blocks have their own size cap.
- `ShoppingAgent.__init__` and `MerchantAgent.__init__` (each role's `runtime-messages-api` `orchestrator.py`) build
  the static text and `_tools` once per process; `stream_turn` appends the context message once per turn and calls
  `build_request_messages` per model call.
- `build_tools` in each role's `tools/registry.py` emits the built-ins in a fixed order with the `load_skill` enum sorted
  (the merchant builder adds `run_analysis` after them when enabled), then extensions in the order given, then
  `web_search` when enabled; every registered tool ships on every request, and the executor decides on arrival whether
  a call can be served.
- The Agent SDK runtimes pass the same static text (plus `SKILL_TOOL_ADAPTER`) and the same contracts, and the SDK caches
  them; the hosted manifests carry the text as `system.md`, which `scripts/check.py` compares with the builder.
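
A minimal sketch of a tool list fixed at construction and gated on arrival. `ToyAgent` and the `available` argument are
hypothetical, `<parameter>` is a placeholder, and the tool entries are stubs rather than full definitions:

```python
class ToyAgent:
    """Hypothetical agent: tool membership and order are decided once, in the constructor."""

    def __init__(self, skills, extensions=(), enable_web_search=False):
        load_skill = {
            "name": "load_skill",
            "input_schema": {
                "type": "object",
                # Sorting makes the enum independent of the order the skills were discovered in.
                "properties": {"<parameter>": {"type": "string", "enum": sorted(skills)}},  # placeholder name
            },
        }
        tools = [{"name": "search_products"}, load_skill]  # built-ins in a fixed order (stub entry)
        tools.extend(extensions)  # extensions keep the order given
        if enable_web_search:
            tools.append({"name": "web_search"})  # stub entry, always last
        self._tools = tools

    def request_tools(self):
        """Every request ships the same list."""
        return self._tools

    def execute(self, name, available):
        """Refuse a call that cannot be served now, instead of hiding its tool from the request."""
        if name not in available:
            return {"is_error": True, "content": f"{name} is not available in this session"}
        return {"is_error": False, "content": f"ran {name}"}
```

A refused call costs one round; dropping the tool from the request would rewrite the tool span and every span after it.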

## When the rolling marker is skipped

Two kinds of round carry no marker:

- **A session's first call** (no assistant message yet): a one-shot session would pay for the write without a read, and
  the second call's marker covers those messages anyway.
- **A round whose `tool_choice` is not `auto`**: the capped last round, where it is `none`, and, on an earlier model, a
  first round forced by a grounding rule. `tool_choice` is part of the messages span's cache key, so no `auto` round
  reads an entry written under either; the system and tool spans still hit.

Both skips live in `build_request_messages` and the loops' `rolling_breakpoint=` argument; `rolling_conversation_cache`
turns the marker off for debugging.
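
The skip rules fit in one predicate. This is a sketch: `wants_rolling_marker` is a hypothetical name, it folds together
checks the reference splits between the builder and the loops, and it assumes `tool_choice` is passed as its type
string:

```python
def wants_rolling_marker(messages, tool_choice="auto", rolling_conversation_cache=True):
    """Hypothetical: decide whether this call marks its newest persisted block."""
    if not rolling_conversation_cache:
        return False  # debugging switch
    if not any(message["role"] == "assistant" for message in messages):
        return False  # first call: a one-shot session would never read the write
    # An entry written under "none" or a forced choice is not read by later "auto" rounds.
    return tool_choice == "auto"
```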

## Long sessions

The loops never edit or drop an earlier message: the models that sign their thinking blocks require an unchanged
history, and it keeps the messages span a cache read. A session is bounded by the model's context window, and a turn
that exceeds it ends with a notice (`reply_notice` in `commerce_common/turn.py`). A deployment whose sessions run long
sets `clear_tool_results_above_tokens` (`commerce_common/config.py`; 0 by default because the feature is in beta): past
that many input tokens the API clears the oldest tool results from its own copy of the conversation, server-side, so
the stored history and its thinking blocks are untouched (`context_management_request_fields`; `docs/deployment.md` has
the header and the platforms). Each clearing re-reads the messages after the cleared results instead of taking them
from cache, and a lower trigger clears more often, so the trigger belongs near the API's default of 100,000 tokens.
Trimming old tool results client-side would invalidate every later thinking block and break the messages span. The
write gates are unaffected either way; provenance lives on the session state.
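
A sketch of how the setting could map to request fields. `clearing_fields` is hypothetical, and the field layout and the
`clear_tool_uses_20250919` edit type are assumptions about the beta API; check them, and the header, against
`docs/deployment.md` before relying on them:

```python
def clearing_fields(clear_tool_results_above_tokens: int) -> dict:
    """Hypothetical: extra request fields that ask the API to clear old tool results server-side."""
    if clear_tool_results_above_tokens <= 0:
        return {}  # the default of 0 sends nothing
    return {
        "context_management": {  # assumed beta layout
            "edits": [
                {
                    "type": "clear_tool_uses_20250919",  # assumed edit type; verify against current docs
                    "trigger": {"type": "input_tokens", "value": clear_tool_results_above_tokens},
                }
            ]
        }
    }


history = [{"role": "user", "content": "find boots"}]
# The full history is still sent; nothing is trimmed on the client.
request = {"messages": history, **clearing_fields(100_000)}
```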

## Config fields that are prompt bytes

The fields marked `(prompt)` in `commerce_common/config.py` and the role configs, plus `enable_analysis` and
`max_items_per_change`, which the merchant tool builder reads, render into the static text or the tool list; changing
one is a redeploy and a miss on the next request:

| Config | Fields |
|---|---|
| `BaseAgentConfig` (`commerce_common/config.py`) | `brand_name`, `assistant_name`, `brand_voice`, `enable_web_search`, `close_on_presentation` |
| `ShoppingAgentConfig` (`shopping_agent/config.py`) | `domain_rules`, `domain_search_notes`, `enable_disclosures`, and the system switches `enable_cart`, `enable_orders`, `enable_policies`, `enable_fulfillment` |
| `MerchantAgentConfig` (`merchant_agent/config.py`) | `enable_analysis`, `require_host_approval`, `approval_surface`, `stage_shows_preview`, and the system switches `enable_listing_edits`, `enable_inventory`, `enable_pricing`, `enable_campaigns`; `max_items_per_change` and `max_search_results` set `maxItems` and `maximum` on tool schemas |

Skills, presentation extensions, and delegates are prompt bytes too. Guardrail limits, memory settings, the latency
knobs (`eager_tool_dispatch`, `rolling_conversation_cache`, `eager_partial_frames`), and cart caps are not;
`tests/test_role_registries.py` asserts this for each.
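
One way to tell the two kinds of field apart is to flip a field and compare bytes. A minimal sketch: `ToyConfig`, its
defaults, `prompt_bytes`, `changes_prompt`, and the `stage_change` tool are hypothetical; only the three field names
come from the configs above:

```python
import json
from dataclasses import dataclass, replace


@dataclass(frozen=True)
class ToyConfig:
    """Hypothetical config; the defaults are made up."""

    brand_name: str = "Example Shop"
    max_items_per_change: int = 20
    eager_tool_dispatch: bool = False


def prompt_bytes(config: ToyConfig) -> bytes:
    """Hypothetical: serialize the tool list and the static text, the two spans a config can reach."""
    items = {"type": "array", "maxItems": config.max_items_per_change}
    tools = [{"name": "stage_change", "input_schema": {"type": "object", "properties": {"items": items}}}]
    static = f"You work for {config.brand_name}."
    return json.dumps({"tools": tools, "system": static}).encode()


def changes_prompt(config: ToyConfig, **change) -> bool:
    """Hypothetical: True when applying the change alters the cached bytes."""
    return prompt_bytes(config) != prompt_bytes(replace(config, **change))
```

Here `max_items_per_change` never appears in the static text, yet it counts as prompt bytes through the tool schema.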

## What breaks a hit

- Anything per request in the static block or the tool list: a name, a cart count, a page, a clock, a request id. The
  context message takes the first four; a request id belongs nowhere.
- A set or dict iterated into prompt text or a schema without sorting.
- `tools[]` membership decided per request (a flag read per request instead of once at construction).
- Rebuilding the static text or the tool list inside the turn instead of in the constructor.
- Persisting the rolling marker into the stored conversation, which then gains one marker per turn until the request
  exceeds the API's limit of four breakpoints.
- Editing or dropping an earlier message, which rewrites the messages span and invalidates signed thinking blocks.
- Toggling a `(prompt)` field, a skill, or an extension on a running deployment; each is a redeploy.
- A prompt variant chosen per request instead of per deployment.
- A prefix under the model's minimum cacheable length, which writes nothing.
- The capped round's `tool_choice: none`, which misses the messages span only; the loops skip the marker there.
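
Three of these (unsorted iteration, a persisted marker, an edited message) can be guarded against without calling the
API. A sketch with hypothetical helpers, assuming stored `content` is either a string or a list of block dicts:

```python
import json


def render_index(skills):
    """Hypothetical: sorting removes a string set's order, which can differ between processes."""
    return "\n".join(f"- {name}" for name in sorted(skills))


def render_schema(schema):
    """Hypothetical: sort_keys removes the dict's insertion order from the bytes."""
    return json.dumps(schema, sort_keys=True)


def history_problems(before, after):
    """Hypothetical: compare snapshots of the stored history taken before and after a turn."""
    problems = []
    if after[: len(before)] != before:
        problems.append("earlier message edited or dropped")
    blocks = [b for m in after if isinstance(m["content"], list) for b in m["content"]]
    if any("cache_control" in block for block in blocks):
        problems.append("marker persisted")
    return problems
```

The `before` snapshot needs to be a deep copy; a shallow one shares its dicts with the live history and hides in-place
edits.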

## How to verify

- `turn_complete` carries `usage` (`usage_totals` in `commerce_common/turn.py`, the turn's calls summed) and
  `elapsed_ms`; every call also logs one line with the same counters and its own time (`log_model_call`, on
  `shopping_agent_runtime.orchestrator` and `merchant_agent_runtime.orchestrator`). Zero cache reads on the second turn
  of a conversation means the prefix changed, the cache entry expired between turns, or the prefix is under the
  minimum cacheable length. The counters worth charting per config version are cache reads as a share of input,
  `elapsed_ms`, rounds per turn, and blocked `tool_result` events by gate.
- `tests/test_role_registries.py` builds each role's prompt and tools twice and compares bytes, checks the cache marks,
  and checks that non-prompt settings change nothing; `commerce-common/tests/test_prompt_assembly.py` covers the block
  builders, the context clock, the rolling marker, and the skip cases; `tests/test_turn_loop.py` pins both loops to the
  same blocks, marker, and clean history. A deployment's tests carry the same three checks.
- In a deployed environment, run one three-turn conversation and read the second and third turns' usage; a proxy or retry
  layer that rewrites requests shows up here and nowhere else.
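
The three-turn check and the read share can be sketched as below over the Messages API `usage` counters, summed per
turn, where `input_tokens` excludes tokens read from or written to cache. `cache_read_share` and `cold_turns`
are hypothetical helpers:

```python
def cache_read_share(usage: dict) -> float:
    """Hypothetical: cache reads as a share of all input tokens (Messages API counter names)."""
    read = usage.get("cache_read_input_tokens", 0)
    total = read + usage.get("cache_creation_input_tokens", 0) + usage.get("input_tokens", 0)
    return read / total if total else 0.0


def cold_turns(turn_usages: list) -> list:
    """Hypothetical: 1-based numbers of the turns after the first that read nothing from cache."""
    return [
        number
        for number, usage in enumerate(turn_usages, start=1)
        if number > 1 and not usage.get("cache_read_input_tokens", 0)
    ]
```

An empty `cold_turns` result does not show that the messages span hit, since the tool and system spans alone produce
reads; a read count that grows from the second turn to the third is the stronger signal.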
