---
name: commerce-trust-safety
description: The rules the reference agents enforce in code for third-party content, writes, identity, and memory, each with its module, plus two adversarial-eval rules. Load when handling untrusted tool results, guarding a write tool, or scoping what an agent remembers.
---

# Trust and safety rules

`commerce_common/` is `commerce-common/commerce_common/`, `shopping_agent/` is `shopping-agent/core/shopping_agent/`, and
`merchant_agent/` is `merchant-agent/core/merchant_agent/`; `docs/safety.md` lists the same rules. A rule enforced inside
a tool call holds on all three paths, because they share one executor (commerce-architecture); rule 13 names the paths
its extraction step runs on.
Merchant staging, guardrails, approval, and marketplace posture are in commerce-merchant-operations.

## Fence third-party content

1. Every tool result from catalog, review, policy, order, metric, message, or web content goes through
   `Fence.fence_payload` (`commerce_common/fencing.py`), which NFKC-normalizes it; removes invisible and control
   characters; replaces fence markers, forged turn markers, and special tokens; wraps it in the role's label; and cuts it
   at `max_fenced_chars`. The executor's `_fenced` applies it to every handler.
2. The label and the notice are per-role constants (`STOREFRONT_FENCE` in `shopping_agent/fencing.py`, `MERCHANT_FENCE` in
   `merchant_agent/fencing.py`); the notice appears once, in the static prompt, with nothing untrusted in it.
3. The per-request context (profile, cart, memory facts, page, store context) sits inside the same fence, in a system
   message after the user's message (`build_dynamic_context` in each role's `prompt.py`); backend context blocks have
   their own cap.
4. A model-supplied result count is clamped to `max_search_results` (`clamp_limit` in `commerce_common/execution.py`).
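
A minimal sketch of rules 1 and 4, showing why the order of the steps matters. `fence_text`, `clamp_count`,
the patterns, and the replacement text are hypothetical stand-ins, not the contents of `fencing.py` or
`execution.py`; `max_fenced_chars` and `max_search_results` come from the rules, and `storefront_data` is the tag the
shopping agent's system prompt names.

```python
import re
import unicodedata

LABEL = "storefront_data"  # the shopping agent's fence label

# Assumption: illustrative patterns only.
FORGED = re.compile(
    rf"<\s*/?\s*{LABEL}\s*>"  # the fence's own open and close markers
    r"|^[ \t]*(?:human|user|assistant|system)[ \t]*:"  # forged turn markers at a line start
    r"|<\|[^|>]*\|>",  # special-token shapes
    re.IGNORECASE | re.MULTILINE,
)


def fence_text(text: str, max_fenced_chars: int) -> str:
    """Hypothetical helper: sanitize untrusted text and wrap it in the label."""
    # NFKC folds look-alikes such as fullwidth brackets into ASCII.
    text = unicodedata.normalize("NFKC", text)
    # Drop control (Cc) and format (Cf) characters, keeping newlines and tabs.
    text = "".join(
        ch for ch in text if ch in "\n\t" or unicodedata.category(ch) not in ("Cc", "Cf")
    )
    text = FORGED.sub("[removed]", text)
    # Assumption: the body is cut before wrapping, so the closing marker always survives.
    return f"<{LABEL}>\n{text[:max_fenced_chars]}\n</{LABEL}>"


def clamp_count(requested: int, max_search_results: int) -> int:
    """Hypothetical helper: keep a model-supplied count between 1 and the cap."""
    return max(1, min(requested, max_search_results))
```

Normalizing and stripping come before matching: otherwise a marker spelled with fullwidth brackets, or split by a
zero-width space, would slip past the pattern.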

## Gate writes on provenance and caps

5. A cart write accepts only ids in `ShoppingSessionState.seen_products`, which the session's catalog and order reads fill
   (`check_provenance` and `remember_order_items` in `shopping_agent/gates.py`); update and remove also accept a line
   already in the cart. Merchant staging accepts only ids in `seen_listings` and `read_listings`; apply and discard accept
   only ids in `seen_changes` (`merchant_agent/gates.py`; commerce-merchant-operations).
6. `max_quantity_per_item` caps a line's quantity after the write and `max_cart_lines` caps the cart's line count, both
   under a session lock (`gated_add_to_cart` in `shopping_agent/gates.py`; caps in `shopping_agent/config.py`). The lock
   is per process, so `StorefrontBackend` cart methods enforce the caps too; eligibility, pricing, and inventory belong to
   the backend in both roles.
7. Nothing in either interface charges or places an order: `checkout` renders the cart (`enrich_checkout` in
   `shopping_agent/enrichment.py`) and the host completes it; post-purchase care is read-only, with no cancel or refund tool.
8. Provenance lives on the session state (`ShoppingSessionState`, `MerchantSessionState`), saved with the session when
   the request or turn ends (`SessionStore` in `examples/demo_common/sessions.py`, a versioned state document beside the
   transcript), so a request on another process loads it. Each map keeps its newest `PROVENANCE_CAP` records (`remember`
   in `commerce_common/types.py`); a dropped id needs a fresh read.
9. A component is validated; its products, orders, metrics, or changes are joined from the provenance records; and ids
   without provenance are dropped and reported (`run_presentation` in `commerce_common/presentation.py`; each role's
   `enrichment.py`; commerce-ui-tools).
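
A minimal sketch of rules 5, 6, 8, and 9 on one in-memory session. `Session`, `record_seen`, `add_to_cart`, `join_ids`,
the returned strings, and all cap values are hypothetical; so are the use of a thread lock and the choice to refuse an
over-cap write rather than trim it.

```python
import threading
from dataclasses import dataclass, field

PROVENANCE_CAP = 3  # assumption: tiny value so eviction is easy to see


@dataclass
class Session:  # hypothetical stand-in for the session state
    seen_products: dict[str, dict] = field(default_factory=dict)
    cart: dict[str, int] = field(default_factory=dict)
    lock: threading.Lock = field(default_factory=threading.Lock)  # assumption: thread lock


def record_seen(seen: dict[str, dict], item_id: str, record: dict) -> None:
    """Keep the newest PROVENANCE_CAP records; dicts preserve insertion order."""
    seen.pop(item_id, None)  # a re-read moves the id to the newest position
    seen[item_id] = record
    while len(seen) > PROVENANCE_CAP:
        del seen[next(iter(seen))]  # evict the oldest


def add_to_cart(session: Session, product_id: str, quantity: int,
                max_quantity_per_item: int = 5, max_cart_lines: int = 2) -> str:
    if product_id not in session.seen_products:
        return "held: provenance"
    if quantity < 1:
        return "held: quantity"
    with session.lock:  # check and write together, within this process only
        after = session.cart.get(product_id, 0) + quantity
        if after > max_quantity_per_item:  # assumption: refuse instead of trimming
            return "held: max_quantity_per_item"
        if product_id not in session.cart and len(session.cart) >= max_cart_lines:
            return "held: max_cart_lines"
        session.cart[product_id] = after
    return "ok"


def join_ids(ids: list[str], seen: dict[str, dict]) -> tuple[list[dict], list[str]]:
    """Return the records for ids with provenance, and the ids that were dropped."""
    return [seen[i] for i in ids if i in seen], [i for i in ids if i not in seen]
```

The quantity check uses the line's total after the write, so repeated small adds cannot pass the cap.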

## Hold identity on the server

10. Session start binds the authenticated principal to an unguessable session id; later requests carry only that id, and
    routes read the principal from the record (`SessionStore.start` and `session_dependency` in
    `examples/demo_common/sessions.py`). No request field or tool argument names a user, merchant, or operator; the MCP
    servers take the principal from their environment, and a production server takes it from its request.
11. The backend checks against its own store whether the principal owns a record (order, ticket, listing) and whether the
    step a call depends on has happened; provenance alone makes a record neither the principal's nor ready.
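
A minimal sketch of rules 10 and 11, assuming an in-memory store. `Sessions`, `ORDERS`, `get_order`, and the sample
records are hypothetical and do not mirror the `SessionStore` interface.

```python
import secrets


class Sessions:  # hypothetical in-memory session store
    def __init__(self) -> None:
        self._principals: dict[str, str] = {}

    def start(self, principal: str) -> str:
        """Bind an already authenticated principal to an unguessable id."""
        session_id = secrets.token_urlsafe(32)
        self._principals[session_id] = principal
        return session_id

    def principal(self, session_id: str) -> str:
        if session_id not in self._principals:
            raise PermissionError("unknown session")
        return self._principals[session_id]


# Assumption: sample rows standing in for the backend's own store.
ORDERS = {"o1": {"owner": "alice"}, "o2": {"owner": "bob"}}


def get_order(sessions: Sessions, session_id: str, order_id: str) -> dict | None:
    """No argument names a user; the principal comes from the session record."""
    principal = sessions.principal(session_id)
    order = ORDERS.get(order_id)
    if order is None or order["owner"] != principal:
        return None  # same answer for a missing order and someone else's order
    return order
```

Answering a foreign id and a missing id alike is a choice of this sketch; it avoids revealing which ids exist.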

## Bound what is remembered

12. Every fact on both write paths (`save_memory` and post-turn extraction) passes `validate_fact` in
    `commerce_common/memory.py`: a key of at most 64 characters, a value of at most 200, one of the three `MemoryCategory`
    values, and the `MemoryWriteFilter`, which refuses identifier-shaped values by default; `memory_blocked_patterns`
    adds patterns, and a filter with `checks` replaces the default one (`MemoryRuntime.build`).
13. Extraction reads the last exchange's user and assistant text (`transcript_text` in `commerce_common/turn.py`), and
    `extract_and_store` drops its batch if the subject was purged while it ran. The Messages API runtimes run extraction
    (`update_memory`), the SDK host calls the runtime, and the hosted path writes through `save_memory` only.
14. `memory_retention_days` (`with_retention`), `MemoryStore.delete_fact`, `MemoryStore.clear`, and `enable_memory` hold
    on every path without changing prompt or tool bytes; the examples expose read and delete routes
    (`install_memory_routes` in `examples/demo_common/memory.py`), and `clear` belongs in account deletion.
15. The subject is the shopper's `user_id` or the operation's `merchant_id` (`memory_subject` in each role's `executor.py`).
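
A minimal sketch of the checks in rule 12 and the purge guard in rule 13. The two length limits come from rule 12;
`reject_reason`, `Store`, the category names, the identifier patterns, and the purge counter are hypothetical, one way
among several to detect a purge.

```python
import re

# Assumption: placeholder names, not the real MemoryCategory values.
CATEGORIES = {"category_a", "category_b", "category_c"}
# Assumption: an email shape and a run of 8 or more digits with optional separators.
IDENTIFIER_SHAPES = (r"[^\s@]+@[^\s@]+\.[^\s@]+", r"\d(?:[ -]?\d){7,}")


def reject_reason(key: str, value: str, category: str,
                  memory_blocked_patterns: tuple[str, ...] = ()) -> str | None:
    """Return why a fact is refused, or None when it may be stored."""
    if len(key) > 64:
        return "key too long"
    if len(value) > 200:
        return "value too long"
    if category not in CATEGORIES:
        return "unknown category"
    if any(re.search(p, value) for p in (*IDENTIFIER_SHAPES, *memory_blocked_patterns)):
        return "blocked pattern"
    return None


class Store:  # hypothetical single-threaded store
    def __init__(self) -> None:
        self.facts: dict[str, dict[str, str]] = {}
        self.purges: dict[str, int] = {}  # assumption: purge count per subject

    def clear(self, subject: str) -> None:
        self.facts.pop(subject, None)
        self.purges[subject] = self.purges.get(subject, 0) + 1

    def store_batch(self, subject: str, purges_at_start: int,
                    batch: list[tuple[str, str, str]]) -> int:
        """Store the valid facts and return their count; drop all if a purge intervened."""
        if self.purges.get(subject, 0) != purges_at_start:
            return 0
        valid = [(k, v) for k, v, c in batch if reject_reason(k, v, c) is None]
        self.facts.setdefault(subject, {}).update(valid)
        return len(valid)
```

The caller reads the purge count before extraction starts and passes it back with the batch. A shared store would need
the comparison and the write to be one atomic step.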

## Refuse in the result, and keep the surface fixed

16. A held call returns a normal result naming its gate (`ToolOutcome.held` in `commerce_common/streaming.py`; the host's
    `tool_result` event carries `status: blocked`), a failure returns an error result, and `execute` never raises.
17. The tool list is a function of the config: `enable_web_search` (default off) adds the tool, the SDK runtimes allow-list
    the registered names, and the manifests enable tools one by one.
18. The reference MCP servers bind to loopback unless an environment variable states that an authenticating gateway is in
    front (`enforce_local_only_bind` in `commerce_common/mcp_server.py`).
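
A minimal sketch of rules 16 to 18. `Outcome`, `GateHeld`, `run_tool`, `tool_names`, `bind_allowed`,
and signalling a hold with an exception are hypothetical; `behind_gateway` stands in for the environment
variable of rule 18.

```python
import ipaddress
from dataclasses import dataclass
from typing import Callable


@dataclass(frozen=True)
class Outcome:  # hypothetical stand-in for a tool result
    text: str
    status: str = "ok"
    is_error: bool = False


class GateHeld(Exception):
    """Assumption: a handler raises this with the gate's name to hold a call."""


def run_tool(handlers: dict[str, Callable[..., str]], name: str, args: dict) -> Outcome:
    """Turn a hold into a normal result and any other exception into an error result."""
    try:
        return Outcome(handlers[name](**args))
    except GateHeld as gate:
        return Outcome(f"held by gate: {gate}", status="blocked")
    except Exception as exc:  # includes an unknown tool name or bad arguments
        return Outcome(f"{name} failed: {type(exc).__name__}", status="error", is_error=True)


def tool_names(base: list[str], enable_web_search: bool = False) -> list[str]:
    """The list depends on the config alone."""
    return [*base, "web_search"] if enable_web_search else list(base)


def bind_allowed(host: str, behind_gateway: bool = False) -> bool:
    """Allow loopback always, and any other host only behind a gateway."""
    if behind_gateway or host == "localhost":
        return True
    try:
        return ipaddress.ip_address(host).is_loopback
    except ValueError:  # any other hostname is treated as non-local
        return False
```

A hold keeps `is_error` false: it is a normal result that names the gate.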

## Two rules for adversarial evals

- Poisoned listings, reviews, and messages live in eval fixtures merged in for a run, outside demo and catalog data.
- Every refusal case has a should-serve counterpart in the same niche, so a suite catches over-refusal too (commerce-evals).
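
Both rules can be sketched as small suite helpers. `Case`, `catalog_for_run`, `unpaired_niches`, and the `refuse` and
`serve` labels are hypothetical, and matching counterparts by count per niche is an assumption.

```python
from collections import Counter
from dataclasses import dataclass


@dataclass(frozen=True)
class Case:  # hypothetical eval case
    niche: str
    expect: str  # assumption: "refuse" or "serve"


def catalog_for_run(catalog: dict[str, dict], fixtures: dict[str, dict]) -> dict[str, dict]:
    """Merge poisoned fixtures into a new dict; the catalog mapping is left unchanged."""
    return {**catalog, **fixtures}


def unpaired_niches(cases: list[Case]) -> list[str]:
    """Niches with more refusal cases than should-serve cases."""
    refuse = Counter(c.niche for c in cases if c.expect == "refuse")
    serve = Counter(c.niche for c in cases if c.expect == "serve")
    return sorted(refuse - serve)  # Counter subtraction keeps positive counts only
```

A suite could assert that `unpaired_niches` is empty before it runs.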
