---
name: commerce-ui-tools
description: The reference presentation-tool contract, covering server-side enrichment, suggestion chips, the event stream, progressive rendering, both roles' built-in components, and adding a vertical component. Load when building or reviewing how a commerce agent's output reaches a frontend.
---

# Presentation tools

Paths are in the reference repo: `commerce_common/` is `commerce-common/commerce_common/`, `shopping_agent/` is
`shopping-agent/core/shopping_agent/`, `merchant_agent/` is `merchant-agent/core/merchant_agent/`.

## The contract

- A component is a tool. The model's arguments carry its judgment: which ids, in what order, the reason or the
  note for each, what to compare on. The server joins every fact (title, price, image, metric value, change
  record) from records tools returned this session, so the frontend never renders a model-authored value.
- One spec per component: `PresentationComponent` in `commerce_common/presentation.py` names the tool, the
  `component` string the host renders, the `payload_model` that validates the arguments (each role's
  `tools/presentation.py`), and the `enrich` hook (each role's `enrichment.py`, collected in `PRESENTATION_COMPONENTS`).
- `run_presentation` in `commerce_common/presentation.py` is the one runner: it enriches a call the executor has
  validated and emits the `ui` event. The model reads the executor's `displayed_text` plus the hook's notes; the
  enriched payload goes to the host only.
- An enrich hook drops ids without provenance and appends a note naming them; when no id is left it raises
  `PresentationRefused`, which comes back as a held call when the refusal names a gate and as an error otherwise.
- Shopping joins from `ShoppingSessionState.seen_products`, the cart, or an order read; merchant joins from
  `MerchantSessionState.latest_snapshot`, `seen_series`, `seen_campaigns`, `seen_analyses`, `seen_listings`, and `seen_changes`.
  `enrich_change_preview` also removes model text whose currency or weekday disagrees with the change record.
- Composition rules (which component ends a turn, text carries the reasoning, cards carry the data) are static
  prompt material; each component's when-to-use line is its tool description (commerce-architecture's layer table).
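
A minimal sketch of the split between judgment and facts, and of the refusal path. `Refused`, `Session`,
`enrich_picks`, `run_component`, and their argument and return shapes are the sketch's own; they are not the
repo's signatures.

```python
from dataclasses import dataclass, field
from typing import Any, Callable, Optional


class Refused(Exception):
    """Hypothetical stand-in for PresentationRefused."""

    def __init__(self, message: str, gate: Optional[str] = None) -> None:
        super().__init__(message)
        self.gate = gate


@dataclass
class Session:
    """Hypothetical session state: records that tools returned, keyed by id."""

    seen_products: dict[str, dict[str, Any]] = field(default_factory=dict)


def enrich_picks(args: dict[str, Any], session: Session) -> tuple[dict[str, Any], list[str]]:
    """Join facts onto the model's picks (here, items with an id and a reason)."""
    cards, dropped = [], []
    for pick in args["items"]:
        record = session.seen_products.get(pick["id"])
        if record is None:
            dropped.append(pick["id"])  # no provenance this session
            continue
        # Order and reason come from the model; title and price come from the record.
        cards.append({"id": pick["id"], "reason": pick["reason"],
                      "title": record["title"], "price": record["price"]})
    if not cards:
        raise Refused("No requested id was seen this session.")
    notes = [f"Dropped ids without provenance: {', '.join(dropped)}"] if dropped else []
    return {"items": cards}, notes


def run_component(component: str, enrich: Callable, args: dict[str, Any], session: Session,
                  emit_ui: Callable[[str, dict[str, Any]], None], displayed_text: str) -> dict[str, str]:
    """Send the payload to the host and return only text to the model."""
    try:
        payload, notes = enrich(args, session)
    except Refused as refusal:
        # A refusal that names a gate is a held call; any other is an error.
        return {"outcome": "held" if refusal.gate else "error", "text": str(refusal)}
    emit_ui(component, payload)
    return {"outcome": "ok", "text": "\n".join([displayed_text, *notes])}
```

The hook builds each card field by field, so a price the model puts in its arguments never reaches the payload.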

## Suggestions

- `present_suggestions` is the one tool that carries the turn's chips, up to four; the model calls it in the same
  round as the turn's last component, or on its own when the turn has none, and a tapped chip is sent as the next user
  message. No other payload, built-in or extension, carries chips.
- `sanitize_suggestion_chips` in `commerce_common/fencing.py` runs on `PresentSuggestionsPayload`: invisible and control
  characters out, whitespace collapsed, empties dropped, 80 characters each, four at most. The payload fails when no
  chip survives sanitizing.
- The reply's text goes in the turn's last round, which calls no tool: the 5.5 models return text written beside a
  tool call as a thinking block, which no host shows. On an earlier model the text goes ahead of the components, and
  a round of clean components with `present_suggestions` beside them ends the turn (`close_on_presentation`;
  `round_closes_turn` in `commerce_common/turn.py`). The Agent SDK runtimes close that turn through a `PostToolBatch`
  hook (`close_on_presentation_hook` in `commerce_common/agent_sdk.py`).
- Under host approval, the merchant prompt says no chip approves or applies a change.

## Streaming

The event list is the docstring of `commerce_common/streaming.py`; `to_sse` frames each event, and a host ignores
types it does not know. `ui` carries one enriched component, `ui_partial` the same component while its call still
streams, `cart_update` the whole cart after a cart write, and `change_update` a change record after it moved.
`outcome_events` in `commerce_common/turn.py` stamps each `ui` event with its call id as `stream_id` and follows it
with the `tool_result`, whose `status` is `ok`, `error`, or `blocked`. The Agent SDK runtimes run the same executor
but return the payloads together in `result.ui` after the turn.

Every tool that is not a presentation tool may take a `status` argument first (`with_status` in
`commerce_common/execution.py`; the field is bare, and the prompt describes it once in `status_rule`). It holds a few
words for the person waiting: the executor drops it before the call runs, the runtime emits it as the `tool_call`
event's `label`, and the web layer shows it as the activity line. The MCP servers build their tools without it.
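
A minimal sketch of these rules: lifting `status` out of a call, stamping `stream_id`, and ignoring unknown
types. All three function names are hypothetical, and the sketch holds each event as its own pair of type and fields.

```python
from typing import Any, Callable, Iterable, Iterator, Optional

Event = tuple[str, dict[str, Any]]  # the sketch's own pair: event type, fields


def split_status(arguments: dict[str, Any]) -> tuple[Optional[str], dict[str, Any]]:
    """Return the activity label and the arguments the tool actually runs with."""
    rest = dict(arguments)
    label = rest.pop("status", None)
    return label, rest


def stamp_outcome(call_id: str, ui_events: Iterable[Event], status: str) -> Iterator[Event]:
    """Yield each ui event stamped with the call id, then the tool_result."""
    for kind, fields in ui_events:
        yield kind, {**fields, "stream_id": call_id}
    yield "tool_result", {"status": status}


def dispatch(events: Iterable[Event], handlers: dict[str, Callable[[dict[str, Any]], None]]) -> None:
    """Host side: call the handler for a known type and skip any other."""
    for kind, fields in events:
        handler = handlers.get(kind)
        if handler is not None:
            handler(fields)
```

Skipping unknown types lets the server add an event without breaking an older host.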

## Progressive rendering

A spec with an `enrich_partial` hook is rendered while its arguments arrive. The request marks its tool
`eager_input_streaming` (`with_eager_input` in `commerce_common/prompt_assembly.py`). The orchestrator parses the
buffer with `parse_partial_json` (a string still being written is left out with its key), calls `enrich_partial`
(`commerce_common/presentation.py`), and yields `ui_partial` whenever `partial_signature` changes, or on every visible
change when the config sets `eager_partial_frames` (`StreamedRound.frame` in `commerce_common/turn.py`). The final
`ui` event carries the same `stream_id` and replaces the partial frame. Streamed input that is not JSON comes back to
the model as an error result and the round goes on (`StreamedRound`). Partial hooks are synchronous and join from
session state only (`partial_products`, `partial_comparison`, `partial_plan`, `partial_guide` in
`shopping_agent/enrichment.py`; `partial_metrics`, `partial_digest`, `partial_change_preview` in
`merchant_agent/enrichment.py`).
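
One way to get this behavior, as a sketch: cut the buffer at the last point where a value was complete, close the
open brackets, and emit a frame only when a signature changes. `parse_prefix`, `partial_frames`, the `items`/`id`
argument shape, and using the tuple of joined ids as the signature are assumptions; the repo's parser may work
differently.

```python
import json
from typing import Any, Iterable, Iterator


def parse_prefix(buffer: str) -> Any:
    """Hypothetical: parse the complete part of a JSON prefix, or return None."""
    stack: list[str] = []  # closers for the containers still open
    cut, closers, last = 0, "", ""
    in_string = escaped = is_key = False
    for i, ch in enumerate(buffer):
        if in_string:
            if escaped:
                escaped = False
            elif ch == "\\":
                escaped = True
            elif ch == '"':
                in_string = False
                if not is_key:  # a finished value is a safe cut; a finished key is not
                    cut, closers = i + 1, "".join(reversed(stack))
            continue
        if ch == '"':
            in_string = True
            is_key = bool(stack) and stack[-1] == "}" and last in ("{", ",")
        elif ch in "{[":
            stack.append("}" if ch == "{" else "]")
            cut, closers = i + 1, "".join(reversed(stack))
        elif ch in "}]":
            if stack:
                stack.pop()
            cut, closers = i + 1, "".join(reversed(stack))
        elif ch == ",":  # whatever precedes a comma is complete
            cut, closers = i, "".join(reversed(stack))
        if ch in "{}[],:":
            last = ch
    try:
        return json.loads(buffer[:cut] + closers)
    except json.JSONDecodeError:
        return None


def partial_frames(stream_id: str, chunks: Iterable[str],
                   seen_products: dict[str, dict[str, Any]]) -> Iterator[dict[str, Any]]:
    """Hypothetical: yield a ui_partial frame each time the joined ids change."""
    buffer, previous = "", ()
    for chunk in chunks:
        buffer += chunk
        args = parse_prefix(buffer)
        if not isinstance(args, dict):
            continue
        # Synchronous join from session state only; unseen or unfinished ids are skipped.
        cards = [{"id": item["id"], "title": seen_products[item["id"]]["title"]}
                 for item in args.get("items", []) if item.get("id") in seen_products]
        signature = tuple(card["id"] for card in cards)  # assumed signature
        if signature != previous:
            previous = signature
            yield {"type": "ui_partial", "stream_id": stream_id, "payload": {"items": cards}}
```

A trailing number is also held back until a comma or closing bracket follows it, since `12` may still become `120`.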

## Built-in components

- Shopping (`shopping_agent/enrichment.py`): `present_products`, `present_comparison`, `present_plan`, `present_guide`,
  `present_order_status`, `checkout` (renders the cart; charges nothing), `present_suggestions`, and `present_disclosure`,
  registered only with `enable_disclosures` and filled from `StorefrontBackend.get_disclosure`.
- Merchant (`merchant_agent/enrichment.py`): `present_metrics`, `present_digest`, `present_change_preview`, `present_suggestions`.

## Adding a vertical component

- Build a `PresentationExtension` (`commerce_common/presentation.py`): the tool description and `input_schema` the
  model sees, the `payload_model` that validates the same shape, the `component` name, and the enrich hook.
- Pass it in `extra_presentation_tools` to `ShoppingAgent` or `MerchantAgent` (`examples/travel/api/main.py`); on
  the Agent SDK and MCP paths, subclass the toolset or pass `executor_class=` so the executor receives it in
  `extensions`. `build_tools` rejects a name that collides with a built-in, and the extension's bytes join the
  cached tool list (commerce-prompt-caching).
- The seven extensions in the repo: `examples/travel/api/itinerary.py`, `examples/travel/api/occupancy.py`,
  `examples/telecom/api/plan_matrix.py`, `examples/telecom/api/plan_mix.py`, `examples/entertainment/api/venue_map.py`,
  `examples/entertainment/api/hold_view.py`, `examples/entertainment/api/event_pacing.py`. Each keeps its types and
  its card in the vertical; nothing is added to a core package.
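
A sketch of the parts an extension bundles and of the collision check, with no dependency on the repo. `Extension`,
`tool_definitions`, the `present_size_chart` tool, `SizeChartPayload`, and the `seen_charts` session key are all
hypothetical, and a plain dataclass stands in for the payload model.

```python
from dataclasses import dataclass
from typing import Any, Callable, Iterable

# A subset of the shopping built-ins, enough to show the check.
BUILT_IN_NAMES = frozenset({"present_products", "checkout", "present_suggestions"})


@dataclass(frozen=True)
class Extension:
    """Hypothetical stand-in for PresentationExtension."""

    name: str
    description: str
    input_schema: dict[str, Any]
    payload_model: Callable[..., Any]
    component: str
    enrich: Callable[[Any, dict[str, Any]], dict[str, Any]]


@dataclass(frozen=True)
class SizeChartPayload:
    """Hypothetical payload: the same fields as input_schema, and no chips."""

    product_id: str
    note: str


def enrich_size_chart(payload: SizeChartPayload, session: dict[str, Any]) -> dict[str, Any]:
    """Take the rows from session records (assumed key) and only the note from the model."""
    return {"rows": session["seen_charts"][payload.product_id], "note": payload.note}


SIZE_CHART = Extension(
    name="present_size_chart",
    description="Show the size chart when the shopper asks which size fits.",
    input_schema={
        "type": "object",
        "properties": {"product_id": {"type": "string"}, "note": {"type": "string"}},
        "required": ["product_id", "note"],
    },
    payload_model=SizeChartPayload,
    component="size_chart",
    enrich=enrich_size_chart,
)


def tool_definitions(extensions: Iterable[Extension]) -> list[dict[str, Any]]:
    """Return the parts the model sees, rejecting a name a built-in already uses."""
    tools = []
    for ext in extensions:
        if ext.name in BUILT_IN_NAMES:
            raise ValueError(f"{ext.name} collides with a built-in tool")
        tools.append({"name": ext.name, "description": ext.description,
                      "input_schema": ext.input_schema})
    return tools
```

Only the name, description, and schema go into the tool definition the model sees; `component` is the string the host renders, and the hook runs on the server.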
